---
name: quickdesign
description: Use the `quickdesign` CLI to generate AI media — UGC promo videos, image edits, product creatives, video upscales — through Seedance, Kling, Sora2, Nano Banana, and GPT Image. Invoke this skill whenever the user asks for a talking-avatar video, multi-segment ad / promo / explainer, image edit (object swap, angle change, state change), product photoshoot, or video upscale via QuickDesign.
---

# QuickDesign CLI skill

This skill teaches Claude how to plan and execute AI media generation through the `quickdesign` CLI. The CLI wraps QuickDesign's hosted models (Seedance 2.0 R2V/I2V, Kling, Sora 2, Nano Banana, GPT Image, video upscale) so a Claude session can produce videos and images directly from Bash without managing API keys, job polling, or storage uploads.

## When to invoke

- **Talking-avatar / UGC video** — "make a 30-second ad where this person says X", "convert this script to a video", "create a creator-selfie clip"
- **Multi-segment promo / explainer** — anything where total speech is >15s (single Seedance segment cap) or where the user wants angle cuts / framing progression
- **Image edit / generation** — angle change, state change, product on white background, lifestyle composite, brand-kit-styled creatives, multi-product reference composition
- **Video upscale** — bring 720p / 1080p output to 1080p / 4K
- **Bulk / batch creative production** — "do this for each of these 5 product photos"

Do NOT use for: pure text generation, code edits, search — those have their own tools.
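
The 15s cap that separates a single clip from a multi-segment job comes down to a ceiling division. A minimal sketch, assuming the total speech length is already known in whole seconds; `segments_needed` is a hypothetical helper, not a `quickdesign` command:

```bash
# Hypothetical helper: minimum segment count for a given speech length.
# Assumption: $1 is the total speech length in whole seconds.
segments_needed() {
  local total="$1" cap=15               # 15s = single Seedance segment cap
  echo $(( (total + cap - 1) / cap ))   # integer ceiling division
}

segments_needed 12   # → 1
segments_needed 30   # → 2
segments_needed 40   # → 3
```

Treat the result as a lower bound: sentence breaks and narrative beats may call for more, shorter segments.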

## Cardinal rules (read first, every time)

These apply to every generation. Breaking any of them produces visible defects.

0. **Default video model = `seedance-2.0-r2v` for ANY UGC / talking-avatar / promo / explainer / multi-scene work, regardless of duration or segment count.** Don't downgrade to `seedance-2.0-i2v` because the script is "short enough". R2V handles a 4-15s single shot just as well as a multi-segment job, and starting on R2V preserves every primitive this skill depends on (`@Image1` references, multiple `--reference-image` flags, `--reference-audio` voice continuity). Switch off R2V only on **explicit user opt-in** ("use Sora 2") or if R2V is unavailable in the registry.

   ⚠️ **The name "i2v" (image-to-video) is misleading.** R2V also handles the single-image-to-video flow: just pass one `--reference-image`. Don't pick i2v because the task reads as "image to video" in plain English. A reasoning chain like *"user wants to animate static images → image-to-video → therefore seedance-2.0-i2v"* is the silent regression this rule exists to prevent. Even when you're animating a single banana edit with no speech and no multi-ref needs, R2V is still the default; i2v adds nothing and forfeits those primitives if the next iteration of the task DOES need them.

   See `models/seedance-2.0-r2v.md`.

1. **Use `@Image1` / `@Audio1` / `@Video1` reference labels in prompts, and pass EVERY relevant photo as a separate reference.** Both `nano-banana-2` (image edit) and Seedance 2.0 R2V (video) accept multiple `--reference-image` flags. If the user uploaded a product from two angles, pass both — describing the second one in prose is a regression. Don't re-describe the person, wardrobe, or product in words; that competes with the reference image and causes drift.

   ❌ **Wrong** — verbose verbatim re-description of `@Image1`:
   ```
   Authentic UGC photo of the woman from the reference (long wavy brown
   hair, natural glowy makeup, glossy peach-coral lips, gold hoop earrings,
   pearl choker, soft smile), wearing the beige suede sneakers from the
   second reference, in a cozy minimal bedroom...
   ```
   Banana already SEES her hair / makeup / lips / jewelry in `@Image1` and the sneaker color / silhouette / sole in `@Image2`. Re-describing them tells the model "ignore the references, paint from this prose", which competes with the visual anchor and causes drift.

   ✅ **Right** — labels do the work, prose only describes what's NEW:
   ```
   Edit @Image1: change pose to iPhone mirror selfie. Add a white ribbed
   tank top + oversized baggy jeans. Sneakers matching @Image2 visible at
   the bottom of the frame. Keep face, hair, makeup, jewelry, and
   lighting unchanged from @Image1.
   ```

   See `references/multi-reference-pattern.md` and the per-model card under `models/`.

2. **Multi-segment voice continuity = `--reference-audio` from Seg 1's extracted audio.** Generate Seg 1 first → get it approved (Rule 9) → extract its audio with `ffmpeg -vn -acodec libmp3lame` → pass that mp3 as `--reference-audio` to Segs 2..N. Without this, every segment picks a different voice. See `references/voice-continuity.md`.

3. **Suppress the layered music bed and burned subtitles with a minimal directive only.** Add two short lines to the prompt: `No music score.` and `No subtitles or on-screen text.` That's it. Do NOT enumerate the ambient sounds you want to keep ("street noise, café chatter, espresso machine"). Seedance produces natural ambience on its own, and over-prescribing it makes the audio feel scripted. See `references/no-music-no-subtitles.md`.

4. **For burned-in captions, use `quickdesign video subtitle` AFTER generation.** Never let the video model burn its own captions via the prompt: that text is hallucinated rather than transcribed. The dedicated subtitle endpoint runs real ASR (ElevenLabs) and renders accurate karaoke-style captions. See `references/auto-subtitle.md`.

5. **Confirmation gates: pause before spending credits, even in auto mode.** Auto mode reduces friction for **low-cost reversible work** (file edits, research, planning). Paid AI generation is neither low-cost nor reversible, so auto mode does NOT remove these gates; at most it skips the wait on the plan summary. Always:
   - **Plan summary BEFORE any video generation** (Type / Model / Duration / Cost / Script). Surface it, then either wait for an explicit "go" (normal mode) OR proceed immediately while keeping the plan visible above the bash call, so the user can kill the task before the spend completes (auto mode). The plan must arrive BEFORE the bash invocation, never after.
   - **Banana edit reference BEFORE feeding it into Seedance R2V** → show the edit, wait for visual approval. Banana ~12cr, Seedance ~250-500cr; a wrong reference auto-chained burns 50× the cost. This gate does NOT compress in auto mode.
   - See `references/confirmation-rules.md` for full auto-mode interplay.

6. **For *choice* gates use the `AskUserQuestion` tool, not free-form prose.** Model picker, transition style, resolution, banana edit approve / regenerate / cancel — call `AskUserQuestion` with a structured option list and put your recommendation FIRST with `(Recommended)`. See `references/confirmation-rules.md`.

7. **When an avatar is supplied AND the setting doesn't change, EDIT the avatar; don't regenerate it.** Compose-style banana prompts ("Compose a vertical 9:16 UGC selfie frame...", "Generate a creator-selfie scene...") make the model render a fresh AI-looking image inspired by the avatar, losing the source's lighting, grain, and lo-fi authenticity. The result feels synthetic instead of like a real creator's edited selfie. Use edit-style verbs (`Edit @Image1: add ...`, `Take @Image1 as-is and only change ...`, `Keep every pixel of @Image1 except [region]`), don't re-list scene tokens that the reference already shows, and strip quality-upgrade words ("photo-realistic", "studio quality", "8K") from the prompt because they trigger regeneration. See `references/avatar-edit-not-regenerate.md`.

8. **For UGC video, surface the speech-or-silent choice; don't pick silently.** "UGC video" is ambiguous: it could be a spoken creator clip (script-driven, voice + lip-sync) OR a motion-only beat (OOTD reveal, b-roll, animated stills with text overlays in post). Both are legitimate creative formats. Route on the signal in the brief, and ask when there is no strong signal:

   - **Strong signal toward SPOKEN** (just go): user wrote "talking-avatar", "creator says", "voiceover", "explainer", "ad with script", or supplied a script themselves. Build script → put in plan summary → generate with `generate_audio: true` and the quoted speech inline.
   - **Strong signal toward SILENT** (just go): user wrote "OOTD reveal", "motion only", "no audio", "B-roll", "Pinterest aesthetic", or wants a static-image animation reel.
   - **Ambiguous "UGC video" / "promo video" / "ad video"** — call `AskUserQuestion` with two options: spoken (with a draft 4-8 word hook) or silent + post-overlay text. Recommend whichever fits the user's brief better. Do NOT silently default.

   When SPOKEN is selected: never start generation without quoted speech in the prompt. If the user didn't supply one, draft 4-12s of dialogue that fits the brief, surface it in the plan summary, then proceed. Generating with a generic action prompt and no quoted speech produces silent video or model-babbled phonemes — wasted credits.

   See `references/script-and-duration.md` for word-count → duration math.

9. **Multi-segment plans STOP after Seg 1 for visual approval; don't fan out Segs 2..N until the user confirms Seg 1 came out right.** Voice continuity locks Seg 1's audio into every subsequent segment via `--reference-audio`. If Seg 1 has the wrong voice, the wrong avatar identity, a mispronounced word, or off-brand framing, every parallel Seg 2..N inherits that defect. A 4-segment plan at ~250cr/segment = ~1000cr; fanning out automatically from a broken Seg 1 burns ~750cr (3 × 250cr) that didn't need to be spent.

   The flow is:
   1. Plan summary → user approves (Rule 5).
   2. Render Seg 1 only.
   3. **Surface Seg 1's video URL in the chat** + call `AskUserQuestion` with options:
      - **Looks good — render Segs 2..N** *(Recommended if Seg 1 is clean)*
      - **Re-render Seg 1** (adjust prompt / reference / duration)
      - **Cancel the multi-segment plan**
   4. Only on "Looks good" → fan out Segs 2..N in parallel with the extracted audio.

   This gate does NOT compress in auto mode. The Seg 1 → Seg N spend multiplier is the same regardless of how patient the user is. See `pipelines/ugc-video.md` for the canonical multi-segment flow.

10. **Camera stays put. Don't change angle / framing unless the user explicitly asks for it.** Documentary-style UGC (street interview, kitchen demo, founder POV, customer testimonial, vlog-style) reads as **one continuous camera point**, not a multi-angle cut sequence. Default to: same framing (e.g., mid-shot eye-level), same distance, avatar in roughly the same position across every segment. The "transition" between segments is the avatar's gesture / line / micro-expression — not an angle cut.

    ❌ **Wrong defaults** (silent regression — produces a "shot-by-Director-of-Photography" feel that destroys UGC authenticity):
    - Seg 1 mid-shot → Seg 2 over-shoulder → Seg 3 close-up
    - "Push in slowly on the speaker"
    - "Cut to product close-up on the punchline"
    - Each `nano-banana-2` segment ref using a different angle of the same person

    ✅ **Right default** (UGC authenticity preserved):
    - Same source frame or near-identical angle/lighting across every segment. Only the avatar's hand position, gaze, or expression changes between segments.

    Only switch to multi-angle when the user explicitly asks: "alternate angles each segment", "cinematic cut to close-up at the hook", "include an over-shoulder shot of the product", "studio-style multi-cam UGC". When unsure, ask via `AskUserQuestion`: *Fixed camera (recommended for documentary UGC) / Multi-angle (cinematic cuts).*

    See `references/first-frame-not-camera-motion.md` for the related rule about static framing vs. described camera motion.

11. **Audit ALL the references the user supplied — product alone is not enough for UGC.** When the brief is "make a UGC video for this product" and the user supplied ONLY a product photo, STOP before generating. Seedance R2V needs anchored references for: the **product**, the **avatar / creator** (face, build, vibe), and the **scene / location** (kitchen, bathroom, gym, sidewalk). Prose can describe the product in detail, but if you describe the avatar in prose only, Seedance will hallucinate a generic-looking person — usually a synthetic-feeling Caucasian woman in her 20s — and the scene will read as stock B-roll, not the brand's world. The result fails the "doesn't look made" bar.

    Before generation, audit the supplied media:
    - **Product image**: almost always present. Pass as `--reference-image` with prompt label `@Image1`.
    - **Avatar / creator image**: if the user provided one, pass it as a separate `--reference-image` and label it `@Image2`. If not, **call `AskUserQuestion`** before generating: *Upload a creator headshot / Pick from QuickDesign avatar library (5,000+ portraits) / Proceed with prose-described creator (synthetic-look risk).* Recommend "Pick from library" if the user supplied only a brief.
    - **Scene / location image**: if the brief calls for a "kitchen scene", "bathroom mirror selfie", "office desk POV", etc., ask whether the user has a reference photo of the actual room. Pass as `@Image3` if supplied.

    The Seedance R2V call should look like:
    ```bash
    quickdesign video generate --provider seedance \
      --reference-image product.jpg \
      --reference-image avatar.jpg \
      --reference-image scene.jpg \
      --aspect-ratio 9:16 --duration 12 --resolution 1080p \
      -p '@Image2 in @Image3, holds @Image1 toward camera. She says: "..." No music score. No subtitles or on-screen text.' \
      -o seg1.mp4 --wait
    ```
    `@Image1`/`@Image2`/`@Image3` labels do the heavy lifting; prose only describes the action and quoted speech. See `references/multi-reference-pattern.md`.
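
Rules 1 and 11 both reduce to "one `--reference-image` flag per photo". A minimal sketch of a wrapper that does this for any number of photos, assuming flag order determines the `@ImageN` numbering (as the Rule 11 example implies). `r2v_with_refs` is a hypothetical name, and the duration / ratio / resolution values are simply copied from that example:

```bash
# Hypothetical wrapper: r2v_with_refs PROMPT OUTPUT IMAGE [IMAGE...]
# Assumption: the Nth --reference-image flag becomes @ImageN in the prompt.
r2v_with_refs() {
  local prompt="$1" out="$2" img i=1 n
  shift 2
  n=$#
  for img in "$@"; do
    echo "@Image$i = $img" >&2              # label map, to check against the prompt
    set -- "$@" --reference-image "$img"    # append one flag pair per photo
    i=$((i + 1))
  done
  shift "$n"                                # drop the bare paths, keep the flag pairs
  quickdesign video generate --provider seedance "$@" \
    --aspect-ratio 9:16 --duration 12 --resolution 1080p \
    -p "$prompt" -o "$out" --wait
}
```

Usage: `r2v_with_refs "$prompt" seg1.mp4 product.jpg avatar.jpg scene.jpg`. The printed label map makes a swapped product / avatar order easy to spot.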
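
Rules 2 and 9 can be sketched together as a fan-out step that refuses to run until Seg 1 is approved. Assumptions: `fan_out` is a hypothetical helper, the literal `approved` stands in for the "Looks good" answer from `AskUserQuestion`, and each segment's prompt lives in a hypothetical `segN.txt` next to its `segN.png`:

```bash
# Hypothetical helper: fan_out APPROVAL SEGMENT_COUNT
# Assumptions: seg1.mp4 exists; segN.png and segN.txt exist for N = 2..count.
fan_out() {
  local approval="$1" n="$2" i=2 pids="" pid failed=0
  if [ "$approval" != "approved" ]; then
    echo "Seg 1 not approved; nothing rendered" >&2
    return 1
  fi
  # Extract Seg 1's audio once; every later segment reuses this file.
  ffmpeg -y -i seg1.mp4 -vn -acodec libmp3lame -q:a 2 seg1-audio.mp3 || return 1
  while [ "$i" -le "$n" ]; do
    quickdesign video generate --provider seedance \
      --reference-image "seg$i.png" --reference-audio seg1-audio.mp3 \
      --duration 12 --aspect-ratio 9:16 --resolution 1080p \
      -p "$(cat "seg$i.txt")" -o "seg$i.mp4" --wait &
    pids="$pids $!"                         # remember each background job
    i=$((i + 1))
  done
  # Wait on each PID separately so a single failed segment is not masked.
  for pid in $pids; do wait "$pid" || failed=1; done
  return "$failed"
}
```

Usage: `fan_out approved 4` renders Segs 2..4 in parallel and returns non-zero if any of them failed.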
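
Rules 3, 8, and 10 are partly checkable on the prompt string before any credits are spent. A rough sketch, assuming plain substring matching is good enough for a first pass; `lint_video_prompt`, its mode words, and the camera phrase list (taken from the Rule 10 examples) are illustrative only:

```bash
# Hypothetical helper: lint_video_prompt spoken|silent PROMPT [fixed|multi]
# Prints one line per problem; returns 0 only when none were found.
lint_video_prompt() {
  local mode="$1" p="$2" cam="${3:-fixed}" bad=0 line
  # Rule 3: both suppression lines must appear verbatim.
  for line in "No music score." "No subtitles or on-screen text."; do
    case "$p" in *"$line"*) ;; *) echo "missing: $line"; bad=1 ;; esac
  done
  # Rule 8: spoken clips need a double-quoted span.
  if [ "$mode" = "spoken" ]; then
    case "$p" in *\"?*\"*) ;; *) echo "missing: quoted speech"; bad=1 ;; esac
  fi
  # Rule 10: flag camera-change phrases unless the user opted into multi-angle.
  # Assumption: this short phrase list is not exhaustive.
  if [ "$cam" = "fixed" ] &&
     printf '%s\n' "$p" | grep -Ei 'push in|cut to|over-shoulder|close-up' >/dev/null; then
    echo "camera change in a fixed-camera prompt"
    bad=1
  fi
  return "$bad"
}

lint_video_prompt spoken '@Image1 waves. She says: "Try this." No music score. No subtitles or on-screen text.' && echo ok   # prints "ok"
```

This is a heuristic: a leftover `"..."` placeholder passes the speech check, and a phrase like "cut to" inside the dialogue trips the camera check.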
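
One possible shape for the Rule 5 plan summary, with the Rule 9 arithmetic folded into the cost line. `plan_summary` and its layout are assumptions; it also assumes equal-length segments and a per-segment price looked up beforehand with `quickdesign cost`:

```bash
# Hypothetical helper:
#   plan_summary TYPE MODEL SEGMENTS SECONDS_PER_SEG CREDITS_PER_SEG SCRIPT
# Assumption: every segment has the same duration and price.
plan_summary() {
  local segs="$3" secs="$4" cr="$5"
  printf 'Type:     %s\n' "$1"
  printf 'Model:    %s\n' "$2"
  printf 'Duration: %d x %ds = %ds\n' "$segs" "$secs" $((segs * secs))
  # Segs 2..N are the share of the spend held behind the Seg 1 gate.
  printf 'Cost:     ~%dcr (~%dcr held until Seg 1 is approved)\n' \
    $((segs * cr)) $(((segs - 1) * cr))
  printf 'Script:   %s\n' "$6"
}

plan_summary "UGC promo" seedance-2.0-r2v 4 12 250 "..."
```

With 4 segments at 250cr, the cost line reports ~1000cr total and ~750cr held, matching the figures in Rule 9.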
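
Rule 7 can be screened mechanically before a banana call. A minimal sketch, assuming the three edit-style openers and three quality words named in the rule are the only ones checked; `lint_edit_prompt` is a hypothetical helper:

```bash
# Hypothetical helper: lint_edit_prompt PROMPT
# Assumption: only the openers and words listed in Rule 7 are covered.
lint_edit_prompt() {
  local p="$1" bad=0
  # The prompt should open with an edit-style verb aimed at a reference label.
  case "$p" in
    "Edit @Image"*|"Take @Image"*|"Keep every pixel of @Image"*) ;;
    *) echo "not edit-style"; bad=1 ;;
  esac
  # Whole-word, case-insensitive match on the quality-upgrade terms.
  if printf '%s\n' "$p" | grep -Eiw 'photo-realistic|studio quality|8K' >/dev/null; then
    echo "quality-upgrade word"
    bad=1
  fi
  return "$bad"
}

lint_edit_prompt 'Edit @Image1: add a white ribbed tank top.' && echo ok   # prints "ok"
```

Re-listed scene tokens can't be caught this way; that part still needs a read of the prompt against the reference image.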
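
The three-way routing in Rule 8 can be sketched as a keyword check. `speech_mode` is a hypothetical helper, the keywords are the ones the rule quotes, and sending conflicting signals to `ask` is an assumption rather than something the rule states:

```bash
# Hypothetical helper: speech_mode BRIEF  ->  spoken | silent | ask
speech_mode() {
  local brief spoken=0 silent=0
  brief=$(printf '%s' "$1" | tr '[:upper:]' '[:lower:]')   # case-insensitive match
  case "$brief" in
    *talking-avatar*|*"creator says"*|*voiceover*|*explainer*|*"ad with script"*) spoken=1 ;;
  esac
  case "$brief" in
    *"ootd reveal"*|*"motion only"*|*"no audio"*|*b-roll*|*"pinterest aesthetic"*) silent=1 ;;
  esac
  case "$spoken$silent" in
    10) echo spoken ;;
    01) echo silent ;;
    *)  echo ask ;;   # no signal, or (assumption) both signals at once
  esac
}

speech_mode "Explainer with voiceover"   # → spoken
speech_mode "OOTD reveal, no audio"      # → silent
speech_mode "UGC video for my serum"     # → ask
```

A user-supplied script or a request for a static-image animation reel is also a strong signal, but keywords won't detect it reliably; `ask` maps to an `AskUserQuestion` call.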

## Decision tree — which doc to open first

**By job type:**

| Request | Start here |
|---|---|
| UGC / talking-avatar / promo / explainer / multi-segment ad | `pipelines/ugc-video.md` → `models/seedance-2.0-r2v.md` |
| Image edit (angle, state, multi-product composition) | `models/nano-banana-2.md` → `references/multi-reference-pattern.md` |
| Cinematic single-shot, audio-quality-driven (4/8/12s) | `models/sora2-i2v.md` (only on explicit user opt-in) |
| Budget loop / non-spoken b-roll | `models/kling-3-pro.md` |
| Final video too low-res | `models/topaz-video-upscale.md` (run after concat) |
| Add captions to existing video | `references/auto-subtitle.md` |
| Brand not in Spy Brands library / 0 search results | `references/spybrands-add-on-miss.md` |
| User is on claude.ai (web) and asks about QuickDesign | `references/connecting-claude-ai-via-mcp.md` |
| Publish designs to Meta as ads / analyze own Meta ad performance | `references/deploy-meta.md` |

**By job phase:**

| Phase | Read |
|---|---|
| Plan: script / duration math, narrative beats | `references/script-and-duration.md`, `references/narrative-arc.md` |
| Pre-flight: which model is alive in the registry | `quickdesign video models`, `quickdesign cost --category video` |
| Per-segment reference choice | `references/multi-reference-pattern.md`, `references/narrative-arc.md` |
| Generation: prompt skeleton + gotchas for the model you picked | `models/<slug>.md` |
| Quality gates: banana anatomy check, plan-summary approval | `references/confirmation-rules.md` |
| Post-processing: subtitle, upscale | `references/auto-subtitle.md`, `models/topaz-video-upscale.md` |

## Discover at runtime

The model registry is DB-driven and changes over time (new providers, retired versions, repriced tiers). **Don't hardcode model assumptions** — query the registry first when picking between alternatives.

```bash
quickdesign video models                            # active video models
quickdesign image models                            # active image-edit models
quickdesign cost                                    # all models, grouped by category
quickdesign cost --category video
quickdesign cost <slug> -d <duration> -r <resolution>   # exact compute for one model + params
```
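
A minimal sketch of the pre-flight check for the default model. `quickdesign video models` prints JSON with each model's `slug` under `.data[]`; `model_available` and `pick_video_model` are hypothetical names:

```bash
# Hypothetical helper. Reads each model's slug from .data[] in the JSON output.
model_available() {
  # Require an exact match on the slug field so a
  # longer slug sharing the same prefix does not count.
  quickdesign video models | jq -e --arg slug "$1" '.data[] | select(.slug == $slug)' >/dev/null
}

# Hypothetical helper: print the default slug, or fail instead of guessing.
pick_video_model() {
  local default="seedance-2.0-r2v"
  if model_available "$default"; then
    echo "$default"
  else
    echo "$default not listed; ask the user which model to use" >&2
    return 1
  fi
}
```

Failing instead of falling back keeps the model choice with the user, via the `AskUserQuestion` picker from Rule 6.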

When a new model lands that fits better than the current default, add a card at `models/<slug>.md` (copy the format from any existing card). If the model becomes the new universal default, also update cardinal rule 0 and the decision tree.
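
A small sketch of that copy step, assuming it runs from the skill directory; `new_model_card` is a hypothetical helper and the default template is an arbitrary pick among the existing cards:

```bash
# Hypothetical helper: new_model_card SLUG [TEMPLATE]
# Assumption: the working directory is the one containing models/.
new_model_card() {
  local dest="models/$1.md" template="${2:-models/seedance-2.0-r2v.md}"
  if [ -e "$dest" ]; then                 # never overwrite an existing card
    echo "$dest already exists" >&2
    return 1
  fi
  cp "$template" "$dest" && echo "$dest"  # print the path left to edit
}
```

The copy only supplies the format; the gotchas and prompt skeleton still need rewriting for the new model.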

## Quick start — common commands

```bash
# Auth (one-time, browser flow)
quickdesign auth login

# Image edit — angle change / state change / multi-ref product composition
quickdesign image generate \
  --model nano-banana-2 \
  --reference-image ~/path/to/avatar.jpg \
  --reference-image ~/path/to/product.jpg \
  --aspect-ratio 9:16 --resolution 2K \
  -p "@Image1 holds a product matching @Image2 exactly. ..." \
  -o ~/output.png --wait

# Single Seedance R2V (≤15s spoken script — still R2V, not i2v)
quickdesign video generate \
  --provider seedance \
  --reference-image ~/path/to/source.png \
  --aspect-ratio 9:16 --duration 12 --resolution 1080p \
  -o ~/output.mp4 --wait \
  -p '@Image1 in the same setting. <action>. He/She says: "..." No music score. No subtitles or on-screen text. Vertical 9:16 format.'

# Multi-segment Seedance R2V with voice continuity
# 1) Generate Seg 1 (sequential, native audio)
quickdesign video generate --provider seedance --reference-image seg1.png \
  --duration 12 --aspect-ratio 9:16 --resolution 1080p \
  -p '...' -o seg1.mp4 --wait
# 2) STOP for Seg 1 approval (Rule 9), then extract Seg 1 audio
ffmpeg -y -i seg1.mp4 -vn -acodec libmp3lame -q:a 2 seg1-audio.mp3
# 3) Segs 2..N in parallel, each with --reference-audio
quickdesign video generate --provider seedance \
  --reference-image seg2.png --reference-audio seg1-audio.mp3 \
  --duration 12 --aspect-ratio 9:16 --resolution 1080p \
  -p '...' -o seg2.mp4 --wait &
# 4) Concat (mux-only, no quality loss)
printf "file 'seg1.mp4'\nfile 'seg2.mp4'\n" > /tmp/concat.txt
ffmpeg -y -f concat -safe 0 -i /tmp/concat.txt -c copy final.mp4

# Auto-subtitle (karaoke style, post-generation)
quickdesign video subtitle ./final.mp4 \
  --style tiktok --language en \
  -o ./final-subbed.mp4 --wait
```
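
For more than two segments, the concat list is easier to generate than to type. A minimal sketch using a hypothetical `write_concat_list` helper; it writes absolute paths because ffmpeg's concat demuxer resolves relative entries against the list file's location, and it escapes single quotes in file names:

```bash
# Hypothetical helper: write_concat_list LIST_FILE SEGMENT [SEGMENT...]
write_concat_list() {
  local list="$1" f esc
  shift
  : > "$list"                                       # start from an empty list
  for f in "$@"; do
    case "$f" in /*) ;; *) f="$PWD/$f" ;; esac      # make the path absolute
    esc=$(printf '%s' "$f" | sed "s/'/'\\\\''/g")   # ' becomes '\''
    printf "file '%s'\n" "$esc" >> "$list"
  done
}
```

Usage: `write_concat_list /tmp/concat.txt seg1.mp4 seg2.mp4 seg3.mp4`, then the same `ffmpeg -f concat -safe 0` call. Pass the segments explicitly in playback order (a `seg*.mp4` glob sorts `seg10` before `seg2`), and keep resolution and aspect ratio identical across segments, since `-c copy` expects matching streams.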

## File index

```
SKILL.md                           ← you are here: cardinal rules + decision tree + nav
references/                        ← model-agnostic concepts (read for principles)
   confirmation-rules.md           ← gates, AskUserQuestion convention, anatomy self-check
   multi-reference-pattern.md      ← @Image1/@Image2/@Image3 multi-ref usage
   avatar-edit-not-regenerate.md   ← edit-style verbs, don't compose-regen the avatar
   spybrands-add-on-miss.md        ← when `spy brands --search` returns 0: confirm + resolve FB page + `spy add`
   connecting-claude-ai-via-mcp.md ← claude.ai (web) users: how to connect via MCP, what's available vs. CLI-only
   deploy-meta.md                  ← `meta` commands: publish designs as PAUSED Meta ads + insights/report/radar analytics
   voice-continuity.md             ← --reference-audio across multi-segment
   no-music-no-subtitles.md        ← minimal music + subtitle suppression
   auto-subtitle.md                ← post-generation captions (real ASR, not model-burned)
   narrative-arc.md                ← per-segment reference decision tree
   script-and-duration.md          ← word count → segment math, gender-neutral defaults
   first-frame-not-camera-motion.md ← why "static hold" / "slowly zooms" cause defects
   brand-and-moderation.md         ← brand-kit conventions, content moderation
pipelines/                         ← multi-step workflows (model-agnostic where possible)
   ugc-video.md                    ← canonical multi-segment talking-avatar method
models/                            ← per-model reference cards (gotchas + prompt skeletons)
   seedance-2.0-r2v.md             ← DEFAULT for UGC / promo / talking-avatar
   seedance-2.0-i2v.md             ← niche; explicit user opt-in only
   nano-banana-2.md                ← default for image edit + multi-ref product composition
   sora2-i2v.md                    ← cinematic single-shot, opt-in
   kling-3-pro.md                  ← budget alternative for non-spoken b-roll
   topaz-video-upscale.md          ← post-pipeline upscale
```

When the user asks for something specific, jump directly to the relevant file in `models/` or `pipelines/`. The cardinal rules above are the only thing that should always be in active context.
