---
slug: kling-3-pro
category: video_generate
provider: fal
status: budget
description: Kling 3 Pro. Cinematic motion model. Cheaper than Seedance 2.0 R2V at most durations, but it has no reference grammar and no audio-continuity primitive, and its native voice generation falls short of Seedance quality. Use as a budget alternative for simple loops / b-roll / clips without a spoken script, or when the user explicitly asks for Kling.
---

## When to use

- Budget-tight job, simple animation, no spoken voiceover
- Non-UGC b-roll: product rotation, atmospheric loop, abstract motion
- User explicitly named Kling
- Voice continuity / multi-product reference fidelity is NOT required

Don't use for spoken-script UGC: Kling's TTS is weaker than Seedance's native voice, and there's no `--reference-audio` continuity. For talking-avatar work, always start with Seedance R2V.
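
A minimal sketch of these routing rules for a budget-tight job. `pick_video_model` and its arguments are hypothetical.

```bash
# Hypothetical helper: print the model slug for a budget-tight job.
# Args (each "yes" or "no"): user named Kling, spoken script, needs continuity
pick_video_model() {
  named_kling=$1
  spoken=$2
  needs_continuity=$3  # voice continuity or multi-product reference fidelity

  if [ "$spoken" = yes ]; then
    # Spoken-script work always starts at Seedance R2V.
    echo seedance-2.0-r2v
  elif [ "$named_kling" = yes ]; then
    echo kling-3-pro
  elif [ "$needs_continuity" = yes ]; then
    echo seedance-2.0-r2v
  else
    echo kling-3-pro
  fi
}

pick_video_model no no no   # → kling-3-pro
pick_video_model no yes no  # → seedance-2.0-r2v
```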

## Hard facts (live)

```bash
quickdesign cost kling-3-pro -d 5
quickdesign video models | jq '.data[] | select(.slug=="kling-3-pro")'
```

- **Duration grid**: 3..15s (per-second lookup, see `quickdesign cost kling-3-pro -d <n>`)
- **Cost**: `duration_lookup`, meaning each duration has its own listed price; check it before submitting.
- **Reference grammar**: NONE. Single `--image` input only.
- **Audio**: supported via `generate_audio`, but spoken voices are generally weaker than Seedance's.
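
A minimal pre-submit check, assuming the grid accepts whole seconds only. `kling_cost` is a hypothetical wrapper that rejects off-grid durations locally and otherwise runs the same `quickdesign cost` lookup.

```bash
# Hypothetical wrapper: validate the duration, then look up its cost.
kling_cost() {
  d=$1
  # Assumption: only whole-second durations are valid.
  case $d in
    ''|*[!0-9]*)
      echo "duration must be a whole number of seconds" >&2
      return 2
      ;;
  esac
  # Reject anything outside the 3..15s grid.
  if [ "$d" -lt 3 ] || [ "$d" -gt 15 ]; then
    echo "duration ${d}s is outside the 3..15s grid" >&2
    return 2
  fi
  quickdesign cost kling-3-pro -d "$d"
}
```

`kling_cost 8` runs the lookup for an 8s clip; `kling_cost 20` returns status 2 without calling the CLI.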

## Compact prompt skeleton

```
<scene description>. <action / motion verbs OK here, unlike Seedance>.
<aspect ratio> format.
```

Camera-motion phrases ("slowly zooms in", "pans left", "tracking shot") work better here than in Seedance: Kling produces cleaner cinematic motion when the prompt directs the camera explicitly.
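
A minimal sketch of the skeleton filled in with an explicit camera direction. `kling_prompt` is a hypothetical helper, and the scene text and `9:16` ratio are made-up example values.

```bash
# Hypothetical helper: fill the two-line skeleton.
# Args: scene description, action / camera motion, aspect ratio
kling_prompt() {
  printf '%s. %s.\n%s format.\n' "$1" "$2" "$3"
}

# Example values only.
kling_prompt \
  "A ceramic mug on a walnut table, soft morning light" \
  "Camera slowly zooms in while steam rises" \
  "9:16"
# → A ceramic mug on a walnut table, soft morning light. Camera slowly zooms in while steam rises.
# → 9:16 format.
```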

## Sibling models in the Kling family

- `kling-3-standard`: cheaper, simpler animation. Use for loops where Pro's quality bump isn't worth it.
- `kling-2.6-pro`, `kling-2.1-pro`, `kling-2.1-standard`: older versions, retained for users with prior workflows. Default to `kling-3-*` for new work.
- `kling-o1-edit`: fixed-cost edit operation (64cr), niche use.

Compare via `quickdesign cost --category video | grep kling`.
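
To weigh Standard against Pro at the clip lengths you actually need, a small sketch like this prints both quotes per duration. `compare_kling` is hypothetical, and it assumes `kling-3-standard` accepts the same `-d` flag as `kling-3-pro`.

```bash
# Hypothetical helper: print Standard and Pro cost for each duration given.
compare_kling() {
  for d in "$@"; do
    for slug in kling-3-standard kling-3-pro; do
      printf '== %s, %ss ==\n' "$slug" "$d"
      # Assumption: both slugs take -d <seconds>.
      quickdesign cost "$slug" -d "$d"
    done
  done
}
```

For example, `compare_kling 5 10` shows both models at 5s and at 10s.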

## Gotchas

1. **No `audio_urls` continuity**: every segment generates a fresh voice. Multi-segment Kling output has inconsistent voices unless you use an external TTS + lipsync pipeline.
2. **No `@Image1` reference grammar**: descriptive prompts carry more weight than with Seedance R2V. Describe the subject and setting in words instead of pointing at a reference.
3. **Subtitle / music defaults are less aggressive** than Seedance's, but still add `No music score.` + `No subtitles.` to be safe.
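
One way to apply the subtitle / music guard consistently is to append each phrase only when it is missing. A minimal sketch; `add_guards` is a hypothetical helper and matches the phrases literally (case-sensitive).

```bash
# Hypothetical helper: append each guard phrase unless the prompt already has it.
add_guards() {
  prompt=$1
  for guard in "No music score." "No subtitles."; do
    case $prompt in
      *"$guard"*) ;;                 # already present, leave as is
      *) prompt="$prompt $guard" ;;  # missing, append
    esac
  done
  printf '%s\n' "$prompt"
}

add_guards "Waves roll onto a beach. No subtitles."
# → Waves roll onto a beach. No subtitles. No music score.
```

Running it twice on the same prompt adds nothing the second time, so it is safe to call on every segment.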

## Cross-references

- For talking-script UGC use Seedance R2V instead → `./seedance-2.0-r2v.md`
- Voice continuity strategies → `../references/voice-continuity.md`
