---
slug: nano-banana-2
category: image_edit
provider: fal | kie
status: primary
description: Nano Banana 2 (Gemini 2.5 Flash Image). Default for image-edit / multi-ref product composition / angle change / state change. Repeatable --reference-image accepts up to ~5 references; the model reasons over them in submission order as @Image1, @Image2, etc. Cheap (~12cr per 2K edit), fast, and the canonical pre-stage for any UGC video that needs a custom first-frame composition.
---

## When to use

- Avatar holding / wearing a product where you want pixel-faithful product detail (multi-ref: avatar + product side + product top)
- Angle change, state change (mouth empty when source had mouth full, glasses off, etc.)
- First-frame composition before feeding into Seedance R2V — banana ~12cr, Seedance ~250-500cr; a wrong first-frame chained into R2V wastes 50× the cost
- Product on white background, lifestyle composite, brand-kit-styled image

Skip in favor of `seedream-v4.5` if the user is on a tight budget AND the edit is a simple identity pin (no fine-print / brand-text fidelity needed). Banana handles brand text better but costs slightly more.

## Hard facts (live)

```bash
quickdesign cost nano-banana-2 -r 2K --num 1
quickdesign image models | jq '.data[] | select(.slug=="nano-banana-2")'
```

- Resolutions and cost multipliers: `0.5K` (1.5×), `1K` (2×), `2K` (3×, default), `4K` (4×). Cost = `2 (base) × multiplier × num`.
- Default to `2K` for talking-head / selfie / lifestyle edits.
- Use `4K` only when the video integrates a **product** with fine detail (engraving, label text, stitching) where pixel fidelity matters in the downstream Seedance render.
- Aspect ratios: `1:1`, `9:16`, `16:9`, `4:5`. Match the downstream video aspect.
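
A minimal sketch of the cost formula for offline estimates, assuming the base and multipliers listed above are current. `estimate_cost` is a hypothetical local helper, not a `quickdesign` command.

```bash
# Hypothetical helper: cost = 2 (base) x multiplier x num.
# Usage: estimate_cost <resolution> [num]
estimate_cost() {
  local mult2
  # Multipliers are stored doubled so 1.5x stays in integer arithmetic.
  case "$1" in
    0.5K) mult2=3 ;;
    1K)   mult2=4 ;;
    2K)   mult2=6 ;;
    4K)   mult2=8 ;;
    *)    echo "unknown resolution: $1" >&2; return 1 ;;
  esac
  # Divide by 2 at the end to undo the doubling; num defaults to 1.
  echo $(( 2 * mult2 * ${2:-1} / 2 ))
}

estimate_cost 2K 1   # → 6
estimate_cost 2K 2   # → 12
estimate_cost 4K 1   # → 8
```

The formula gives 6 for one 2K image and 12 for two, so confirm with `quickdesign cost` before quoting a price to the user.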

## Multi-reference grammar

Up to ~5 references are well supported. Pass each one with its own `--reference-image` flag, in the order you want them labeled:

```bash
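# Submission order sets the labels. Comments stay up here because text
# after a trailing backslash breaks the line continuation.
#   @Image1 = avatar.jpg        (identity)
#   @Image2 = product-side.jpg  (product hero)
#   @Image3 = product-top.jpg   (product detail)
quickdesign image generate \
  --model nano-banana-2 \
  --reference-image avatar.jpg \
  --reference-image product-side.jpg \
  --reference-image product-top.jpg \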
  --aspect-ratio 9:16 --resolution 2K \
  -p "@Image1 holds a product matching @Image2 exactly. Replicate the stitching / lacing / sole color visible in @Image3. ..." \
  -o ./edit.png --wait
```

See `../references/multi-reference-pattern.md` for the full pattern, common mistakes, and pre-generation checklist.
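
Because labels depend only on submission order, it can help to print the mapping before spending credits. A minimal sketch, assuming the same flags as the command above; `banana_edit` and the `QD` override are hypothetical names introduced here, and the 9:16 / 2K values are just this example's choices.

```bash
# Hypothetical wrapper. Usage: banana_edit <prompt> <out> <ref1> [ref2 ...]
# QD is an assumed override: QD=echo previews the arguments without generating.
banana_edit() {
  local prompt="$1" out="$2"
  shift 2
  if [ "$#" -lt 1 ]; then
    echo "need at least one reference image" >&2
    return 1
  fi
  if [ "$#" -gt 5 ]; then
    echo "warning: more than ~5 references" >&2
  fi
  local n="$#" i=1
  while [ "$i" -le "$n" ]; do
    echo "@Image$i = $1" >&2
    # Append the flag + file to the end, then drop the bare file from the
    # front. After n rounds the arguments are flags in the original order.
    set -- "$@" --reference-image "$1"
    shift
    i=$((i + 1))
  done
  "${QD:-quickdesign}" image generate --model nano-banana-2 "$@" \
    --aspect-ratio 9:16 --resolution 2K -p "$prompt" -o "$out" --wait
}

# Dry run: prints the label map on stderr and the arguments on stdout.
QD=echo banana_edit "@Image1 holds a product matching @Image2 exactly." \
  ./edit.png avatar.jpg product-side.jpg
```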

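## Compact prompt skeleton

This skeleton is compose-style: it renders a new frame from the references. For UGC avatar edits that must keep the source's look, open with an edit-style verb and drop "photo-realistic" (gotcha 0).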

```
Compose a single photo-realistic <aspect-ratio> frame using <N> reference images.
@Image1 is the subject — keep <face / hair / outfit identifying details> identical to the reference.
@Image2 (and @Image3 if supplied) is the product — render the held / worn item to match
@Image2 EXACTLY: <key textures / colors / stitching / brand text>. Do not invent details.
Scene: <setting>. Pose: <one-sentence action>. Lighting: <natural / studio / etc.>.
ANATOMY GUARD: exactly five fingers per hand, no extra digits, two normal feet,
hands and wrists clearly connected to forearms.
```
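
One way to fill the skeleton without losing the anatomy guard is to template it. A minimal sketch: `build_prompt` is a hypothetical helper, and the slot values in the call are made-up examples.

```bash
# Hypothetical helper that fills the skeleton's slots in order:
# aspect, reference count, subject details, product details, scene, pose, lighting.
build_prompt() {
  local aspect="$1" count="$2" subject="$3" product="$4"
  local scene="$5" pose="$6" light="$7"
  # Unquoted heredoc delimiter, so the variables below are expanded.
  cat <<EOF
Compose a single photo-realistic $aspect frame using $count reference images.
@Image1 is the subject: keep $subject identical to the reference.
@Image2 (and @Image3 if supplied) is the product: render the held / worn item to match
@Image2 EXACTLY: $product. Do not invent details.
Scene: $scene. Pose: $pose. Lighting: $light.
ANATOMY GUARD: exactly five fingers per hand, no extra digits, two normal feet,
hands and wrists clearly connected to forearms.
EOF
}

# Example slot values (assumed, for illustration only).
prompt=$(build_prompt "9:16" 3 "face, hair and outfit" \
  "stitching, lacing and sole color" "plain white background" \
  "holding the shoe with both hands" "studio")
printf '%s\n' "$prompt"
```

Pass the result as `-p "$prompt"`; the quotes keep the multi-line prompt as a single argument.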

## Gotchas / failure modes

0. **Compose-mode regenerates the avatar instead of editing it.** When the prompt opens with "Compose a vertical 9:16 UGC selfie frame using two reference images..." or similar, banana renders a fresh, AI-looking image inspired by `@Image1` rather than modifying the source's pixels. The avatar's identity is approximated, but the source's lighting, grain, and lo-fi authenticity are gone, so the output feels synthetic. **For UGC, default to edit-style prompts** (`Edit @Image1: add ...`, `Take @Image1 as-is and only change ...`). Don't re-list scene tokens already shown in the reference, and strip quality-upgrade phrases ("photo-realistic", "studio quality", "8K") because they trigger a full regeneration. See `../references/avatar-edit-not-regenerate.md` for the verb library + setting-lock principle.

1. **Hand / wrist hallucinations** when the subject holds a partially occluded prop. Failure modes: severed wrists, six-finger grips, floating hands, props phasing through fingers. Mitigation:
   - Switch to a TWO-HAND pose when a single-hand grip keeps failing; banana handles two-hand grips far more reliably
   - Add explicit contact verbs ("palm wrapped around the heel, fingers gripping the toe")
   - Add an anatomy guard clause to the prompt: "exactly five fingers per hand, no extra digits, anatomically correct hands and wrists"
   - A silent regen (~12cr) is cheap; the user's attention is not. Use 1-2 silent regens before paging the user. See `../references/confirmation-rules.md`.

2. **Fine print / engraving / label text drops or smears.** When the product has visible text (engraved "925" on jewelry, brand wordmarks, care labels, model numbers, billboard text in scene), banana routinely:
   - Drops the engraving entirely
   - Smears printed labels into illegible squiggles ("garbled text")
   - Replaces logos with similar-but-wrong glyphs

   Mitigation: **name the specific text in the prompt** (`"preserve the engraved 'OTTA 925' wordmark on the silver clasp exactly as in @Image2"`). Don't hand-wave with "preserve branding". The validator service checks for this; if the candidate drops fine print, retry with a sharper prompt.

3. **Identity drift on full-body shots.** Banana is strongest at tight selfie crops; full-body wide shots can drift on face details. Prefer half-body or selfie compositions when identity fidelity is critical.

4. **Re-describing the reference verbatim fights it.** Same principle as Seedance: name the action / state / setting CHANGE, not the unchanged details. "Same person, same outfit, same setting, now without the crystal in mouth" works better than re-describing everything.

5. **`@Image1` syntax is shared with Seedance R2V.** Banana also accepts plain "the first image / second image" wording, but stick with `@Image1` for consistency across the pipeline.
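
Gotchas 0 and 1 can be partly scripted for UGC edits: check the prompt before generating, then cap silent regens. A minimal sketch, where `lint_prompt` and `with_silent_regens` are hypothetical helpers, the phrase list covers only the examples named above, and the generate / check commands are whatever the caller supplies.

```bash
# Hypothetical pre-flight check for UGC edit prompts.
# Prints one line per problem; returns 0 only when none are found.
lint_prompt() {
  local rc=0
  case "$1" in
    [Cc]ompose*) echo "opens with a compose verb"; rc=1 ;;
  esac
  if printf '%s\n' "$1" | grep -Eiq 'photo-realistic|studio quality|8K'; then
    echo "contains a quality-upgrade phrase"; rc=1
  fi
  # Assumption: "five fingers" stands in for the whole anatomy guard clause.
  if ! printf '%s\n' "$1" | grep -iq 'five fingers'; then
    echo "missing anatomy guard"; rc=1
  fi
  return "$rc"
}

# Hypothetical retry loop. Usage: with_silent_regens <generate_cmd> <check_cmd>
# Runs one initial attempt plus up to 2 silent regens, then asks for the user.
with_silent_regens() {
  local attempt=0
  while [ "$attempt" -le 2 ]; do
    if "$1" && "$2"; then
      return 0
    fi
    attempt=$((attempt + 1))
  done
  echo "still failing after 2 regens: page the user" >&2
  return 1
}

lint_prompt "Edit @Image1: add the product from @Image2, exactly five fingers per hand" \
  && echo "prompt ok"   # → prompt ok
```

The lint is plain string matching, so it catches wording slips only; hands and fine print still need a look at the rendered candidate.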

## Cross-references

- Edit-style vs compose-style verbs (avatar authenticity) → `../references/avatar-edit-not-regenerate.md`
- Multi-product reference pattern → `../references/multi-reference-pattern.md`
- Anatomy self-check before paging user → `../references/confirmation-rules.md`
- Resolution decision (2K vs 4K) → `../pipelines/ugc-video.md` (resolution rule)
- Pre-stage for Seedance R2V → `./seedance-2.0-r2v.md`, `../pipelines/ugc-video.md`
