---
slug: seedance-2.0-i2v
category: video_generate
provider: fal | kie
status: niche
description: Seedance 2.0 Image-to-Video. Niche model, almost never the right pick for UGC; default to `seedance-2.0-r2v` instead. This card exists so the agent can recognize the rare cases where i2v is the right call and document why.
---

## When to use

**Almost never.** R2V is the universal default for everything UGC. Use i2v ONLY when at least one of these holds:

- The user has named `seedance-2.0-i2v` explicitly ("use i2v")
- `seedance-2.0-r2v` is unavailable or inactive in the registry (check `quickdesign video models`)
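
A minimal sketch of the registry check, assuming `jq` is installed. The `.data[]` / `.slug` shape matches the query under Capabilities. The `model_available` helper and the sample JSON are hypothetical.

```bash
# Hypothetical helper: reads registry JSON on stdin and succeeds if the slug
# in $1 is listed.
model_available() {
  jq -e --arg slug "$1" \
    'any(.data[]; .slug == $slug)' > /dev/null
}

# Made-up registry response, standing in for `quickdesign video models`.
sample='{"data":[{"slug":"seedance-2.0-i2v"}]}'

if printf '%s' "$sample" | model_available seedance-2.0-r2v; then
  echo "r2v available"
else
  echo "r2v unavailable"
fi
```

Against the live registry this would be `quickdesign video models | model_available seedance-2.0-r2v`. A failed CLI call with empty output also makes the helper return non-zero, so rule that out before treating R2V as unavailable.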

There is **no scenario** where i2v is simpler by enough to justify silently picking it over R2V. R2V accepts a single `--reference-image` cleanly, and from the user's perspective that works exactly like i2v's `--image`. R2V also preserves all the primitives the skill depends on:

- `@Image1` reference grammar
- Repeatable `--reference-image` for multi-product videos
- `--reference-audio` voice continuity for multi-segment videos

i2v silently forfeits all three.
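
One way to make that loss visible is to scan a planned R2V argument list and report what would not survive a switch. This is a rough sketch: `i2v_forfeits` and the file names are hypothetical, and it assumes flags are space-separated from their values and the prompt text appears somewhere among the arguments.

```bash
# Hypothetical helper: prints each R2V primitive in "$@" that i2v would drop.
# ASSUMPTION: flags are passed as `--flag value`, not `--flag=value`.
i2v_forfeits() {
  local images=0 audio=0 grammar=0 arg
  for arg in "$@"; do
    case "$arg" in
      --reference-image) images=$((images + 1)) ;;
      --reference-audio) audio=1 ;;
      *@Image[0-9]*) grammar=1 ;;  # prompt text that uses @Image1, @Image2, ...
    esac
  done
  if [ "$grammar" -eq 1 ]; then echo "reference grammar"; fi
  # A single image maps onto i2v's --image, so only two or more is a loss.
  if [ "$images" -gt 1 ]; then echo "multiple reference images"; fi
  if [ "$audio" -eq 1 ]; then echo "voice continuity"; fi
}

# Placeholder arguments that use all three primitives.
i2v_forfeits --reference-image a.png --reference-image b.png \
  --reference-audio voice.mp3 "@Image1 holds @Image2"
```

Empty output only means nothing would be dropped. It is still not a reason to pick i2v.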

## Capabilities (for reference)

```bash
# Cost for a 12s clip at 1080p
quickdesign cost seedance-2.0-i2v -d 12 -r 1080p
# Registry entry for this model
quickdesign video models | jq '.data[] | select(.slug=="seedance-2.0-i2v")'
```

- Single `--image` input only: no `image_urls[]`, `audio_urls[]`, or `video_urls[]` arrays
- Same duration grid (4–15s), resolutions, and aspect ratios as `seedance-2.0-r2v`
- Native audio: yes, but no voice-continuity primitive
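
The duration and image limits above can be sketched as a preflight check. `i2v_preflight` and the file names are hypothetical, and the helper checks only the 4–15s range; the registry entry is the source of truth.

```bash
# Hypothetical helper: i2v_preflight <duration-seconds> <image>...
# Checks that the duration falls within 4-15 seconds.
i2v_preflight() {
  local duration="$1"
  shift  # the remaining arguments are image paths
  case "$duration" in
    '' | *[!0-9]*) echo "this helper takes whole seconds"; return 1 ;;
  esac
  if [ "$duration" -lt 4 ] || [ "$duration" -gt 15 ]; then
    echo "duration outside 4-15s"; return 1
  fi
  if [ "$#" -ne 1 ]; then
    echo "i2v takes exactly one image"; return 1
  fi
  echo "ok"
}

i2v_preflight 12 hero.png             # prints "ok"
i2v_preflight 12 a.png b.png || true  # prints "i2v takes exactly one image"
```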

## How to apply

Don't pick this model autonomously. If you are considering it, either:

1. Default to `seedance-2.0-r2v` instead, OR
2. Route through `AskUserQuestion` and let the user explicitly pick i2v.
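
A sketch of that routing, combined with the conditions under When to use. `pick_model`, its `yes`/`no` arguments, and the `ask-user` token are hypothetical. Sending the "R2V is unavailable" case to `AskUserQuestion` rather than straight to i2v is one reading of "don't pick autonomously".

```bash
# Hypothetical helper: pick_model <user-named-i2v: yes|no> <r2v-available: yes|no>
pick_model() {
  local user_named_i2v="$1" r2v_available="$2"
  if [ "$user_named_i2v" = "yes" ]; then
    echo "seedance-2.0-i2v"  # explicit request from the user
  elif [ "$r2v_available" = "yes" ]; then
    echo "seedance-2.0-r2v"  # the default
  else
    # ASSUMPTION: placeholder token meaning "call AskUserQuestion".
    echo "ask-user"
  fi
}

pick_model no yes  # prints "seedance-2.0-r2v"
pick_model no no   # prints "ask-user"
```

In this sketch, the only branch that returns i2v is the one where the user asked for it.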

See `../SKILL.md` cardinal rule #0.
