---
slug: seedance-2.0-r2v
category: video_generate
provider: fal | kie
status: primary
description: Seedance 2.0 Reference-to-Video. Universal default for UGC / talking-avatar / promo / explainer work, single AND multi-segment, any duration in the 4–15s grid. Supports labeled reference grammar (@Image1 / @Audio1 / @Video1), repeatable --reference-image for multi-product, and --reference-audio voice continuity across segments. The skill assumes this model unless the registry has retired it.
---

## When to use

**Default for any spoken-script video** — UGC, talking avatar, promo, explainer, multi-scene ad. Don't downgrade to `seedance-2.0-i2v` because the script is "short enough" — R2V handles 4–15s single-shot just as well as multi-segment, with strictly more capability. See `../SKILL.md` cardinal rule #0.

Switch off R2V only on **explicit user opt-in** (`"use Sora 2"`, `"use Kling"`) or if R2V is no longer in the registry.

## Hard facts (live)

```bash
quickdesign cost seedance-2.0-r2v -d 12 -r 1080p   # exact credit cost for 12s at 1080p
quickdesign video models | jq '.data[] | select(.slug=="seedance-2.0-r2v")'   # live registry entry for this model
```

Known behavior:
- **Duration grid**: integer `4..15` seconds (plus `auto`). No 5/10/15 rounding — pick the tightest value that fits the segment script.
- **Resolutions**: `480p`, `720p`, `1080p`. Default to `1080p` for all UGC; `720p` is meaningfully cheaper but soft on faces.
- **Aspect ratios**: `9:16`, `16:9`, `1:1`, `4:3`, `3:4`, `21:9`.
- **Native audio**: on by default. Voice character is generated unless `--reference-audio` locks it to a prior segment.
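
Picking "the tightest value that fits" can be scripted. A minimal sketch, using a speaking rate of about 2 words per second (the natural pace in `../references/script-and-duration.md`). `pick_duration` is a hypothetical helper, not a `quickdesign` command.

```bash
# Hypothetical helper, not part of the quickdesign CLI.
# ~2 spoken words per second (1 second per 2 words).
pick_duration() {
  words=$(( $(printf '%s' "$1" | wc -w) ))
  secs=$(( (words + 1) / 2 ))            # ceil(words / 2) in integer math
  if [ "$secs" -lt 4 ]; then secs=4; fi  # the grid starts at 4s
  if [ "$secs" -gt 15 ]; then            # the grid ends at 15s
    echo "script needs ~${secs}s, split it into segments" >&2
    return 1
  fi
  echo "$secs"
}

# 16 words -> 8s
pick_duration "This bag fits my laptop, my charger, and lunch, and it still looks sharp at dinner."   # → 8
```

It rounds up rather than to the nearest second so the estimate never lands below the script length, and it fails above 15s instead of clamping.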

## Reference grammar

Seedance gives each reference input a positional label that the prompt can cite:

| Flag | Reference label |
|---|---|
| `--reference-image <url\|path>` (repeatable) | `@Image1`, `@Image2`, ... |
| `--reference-audio <url\|path>` (repeatable, max 3) | `@Audio1`, `@Audio2`, `@Audio3` |
| `--reference-video <url\|path>` (repeatable) | `@Video1`, `@Video2`, ... |
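
To see which file a label will point at before writing the prompt, the mapping in the table can be previewed locally. A sketch, assuming each flag type keeps its own counter and numbers follow command-line order; `ref_labels` and the file names are hypothetical.

```bash
# Hypothetical helper: print the label each reference flag should receive.
# ASSUMPTION: one counter per flag type, numbered in command-line order.
ref_labels() {
  img=0; aud=0; vid=0
  while [ "$#" -ge 2 ]; do
    case "$1" in
      --reference-image) img=$((img + 1)); echo "@Image$img = $2"; shift 2 ;;
      --reference-video) vid=$((vid + 1)); echo "@Video$vid = $2"; shift 2 ;;
      --reference-audio)
        aud=$((aud + 1))
        if [ "$aud" -gt 3 ]; then        # max 3 audio references
          echo "too many --reference-audio flags (max 3)" >&2
          return 1
        fi
        echo "@Audio$aud = $2"; shift 2 ;;
      *) shift ;;                        # skip anything that is not a reference flag
    esac
  done
}

ref_labels --reference-image creator.png --reference-audio seg1.mp3 --reference-image product.png
# → @Image1 = creator.png
# → @Audio1 = seg1.mp3
# → @Image2 = product.png
```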

**Don't re-describe what the references already show.** Verbose re-descriptions dilute the reference anchor, which causes cross-segment drift in face / hair / wardrobe / setting / smaller props.

❌ Wrong:
```
A young man with messy brown hair, a short beard, wearing a black t-shirt,
in a casual indoor home setting with a ceiling fan, warm interior lighting.
He says: "..."
```

✅ Right:
```
@Image1 in the same setting. Hands at his sides. He says: "..."
No music score. No subtitles or on-screen text.
```

## What stays in the prompt vs what becomes a reference

| Concept | How to express |
|---|---|
| Identity (face, hair, body type) | `@Image1`; never re-describe |
| Wardrobe / accessories | `@Image1`; re-describing causes drift |
| Setting (room, background) | `@Image1`; add only a "same setting" pin in words |
| Lighting / mood | `@Image1`; a written description competes with the reference image |
| Product detail (stitching, label, engraving) | `@Image2`, `@Image3` (multi-ref); never describe in prose, see `../references/multi-reference-pattern.md` |
| **Action** (gesture, gaze, posture change) | Words, NEW per segment |
| **Dialogue / voiceover** | Words, in `"quoted speech"` form |
| **Camera framing change** (wider/closer) | Words OR a per-segment edited reference |
| **Voice character continuity** | `--reference-audio` from Seg 1; cite it as `@Audio1` in the prompt if you want the link explicit |
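
The voice-continuity row implies a two-step flow: extract Seg 1's audio, then pass it to every later segment. A minimal sketch, assuming `ffmpeg` is installed and that MP3 is an accepted `--reference-audio` format (check before relying on it). `RUN`, `extract_voice`, `segment_refs`, and the file names are hypothetical; by default it only prints.

```bash
# Hypothetical helpers, not part of the quickdesign CLI.
RUN=${RUN-echo}   # dry run by default; set RUN= (empty) to actually call ffmpeg

# Drop the video stream and encode the audio track.
# ASSUMPTION: MP3 is accepted as --reference-audio input.
extract_voice() {
  $RUN ffmpeg -y -i "$1" -vn -c:a libmp3lame -q:a 2 "$2"
}

# Print the reference flags for segment $1 (image $2, Seg 1 voice $3).
segment_refs() {
  printf '%s' "--reference-image $2"
  if [ "$1" -gt 1 ]; then                # Seg 1 creates the voice, later segments reuse it
    printf ' %s' "--reference-audio $3"
  fi
  printf '\n'
}

extract_voice seg1.mp4 seg1-voice.mp3
for n in 1 2 3; do
  segment_refs "$n" creator.png seg1-voice.mp3
done
```

Every later segment points at Seg 1's audio, not at the previous segment's, so all of them share one voice anchor.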

## Compact prompt skeleton

```
@Image1 in the same exact setting throughout.
<one-sentence action/state for this segment>.
He/She/The person says: "<verbatim quoted speech for this segment>".
No music score. No subtitles or on-screen text.
Vertical 9:16 format.
```

For multi-product UGC, the skeleton expands:

```
@Image1 in the same setting. The held product matches @Image2 / @Image3 exactly.
<action>. He/She says: "<script>".
No music score. No subtitles or on-screen text.
Vertical 9:16 format.
```
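
Both skeletons can be filled from one template so that only the action and script change per segment. A sketch under stated assumptions: `build_prompt` and its arguments are hypothetical, product references are assumed to start at `@Image2`, and the action always gets its own line.

```bash
# Hypothetical helper: build_prompt <action> <speaker> <script> [product_ref_count]
build_prompt() {
  action=$1; speaker=$2; script=$3; products=${4:-0}
  if [ "$products" -eq 0 ]; then
    echo '@Image1 in the same exact setting throughout.'
  else
    # ASSUMPTION: @Image1 is the person, product references follow from @Image2.
    refs=''; i=2
    while [ "$i" -le $((products + 1)) ]; do
      refs="${refs:+$refs / }@Image$i"   # join labels with " / "
      i=$((i + 1))
    done
    echo "@Image1 in the same setting. The held product matches $refs exactly."
  fi
  printf '%s\n%s says: "%s".\n' "$action" "$speaker" "$script"
  # Fixed tail, identical for every segment.
  echo 'No music score. No subtitles or on-screen text.'
  echo 'Vertical 9:16 format.'
}

build_prompt 'She lifts the bag to chest height.' 'She' 'Look at this stitching' 2
```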

## Gotchas / failure modes

1. **Auto-layered music bed under voiceover.** Seedance defaults to layering a music track when prompts contain quoted speech. Add `No music score.` to suppress. Don't enumerate ambient sounds you want to keep — over-prescribing makes audio feel scripted. See `../references/no-music-no-subtitles.md`.

2. **Burned-in, hallucinated subtitles.** When a prompt has quoted speech, Seedance burns captions into the pixels, and the caption text is hallucinated (partial sentences, paraphrased words, wrong timing). Always add `No subtitles or on-screen text.` If you actually want captions, run `quickdesign video subtitle` after generation; the dedicated endpoint runs real ASR. See `../references/auto-subtitle.md`.

3. **Multi-segment voice drift.** Without `--reference-audio` from Seg 1's extracted audio, every segment generates a fresh voice character. Always lock the voice by passing that audio (`audio_urls`) to every later segment. See `../references/voice-continuity.md`.

4. **Camera-motion verbs cause defects.** Don't write "slowly zooms in", "pans across", "static hold". Seedance produces natural micro-motion (breathing, gestures, head turns) on its own — explicit verbs override that with mechanical-feeling motion. See `../references/first-frame-not-camera-motion.md`.

5. **Fine print / engravings drop.** When the product has visible text (brand wordmark, hallmarks like "925", model number, care label), Seedance is not guaranteed to preserve it pixel-faithfully across motion. For ads where label fidelity matters: first make sure the source banana edit (or first-frame reference) shows the text legibly, then name the specific text in the prompt, and finally check the rendered first and last frames.

6. **BFF cost inconsistency.** The registry prices a job as `per_second × duration` (e.g. 12s × 21cr/s = 252cr at 1080p). When the registry cache is cold, the current BFF runtime occasionally falls back to the legacy formula `(duration/5) × 200`, which charges 480cr for the same 12s job. Compare your job's actual `token_cost` from `quickdesign video status seedance <reqId>` against the registry figure. This is a known BFF bug, not a CLI bug.
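
Gotchas 1, 2, 4, and 6 are mechanical enough to check in a script: lint the prompt before paying, compare the charge afterwards. A minimal sketch; `lint_prompt` and `check_cost` are hypothetical helpers, the verb list covers only the phrases named in gotcha 4, and the per-second rate is assumed to be a whole number of credits.

```bash
# Hypothetical helper: print each problem found, return 1 if there is any.
lint_prompt() {
  rc=0
  for directive in 'No music score.' 'No subtitles or on-screen text.'; do
    case "$1" in
      *"$directive"*) ;;                           # directive present
      *) echo "missing: $directive"; rc=1 ;;
    esac
  done
  # ASSUMPTION: this short list is illustrative; it also matches inside quoted speech.
  if printf '%s\n' "$1" | grep -Eiqw 'zooms? in|pans? across|static hold'; then
    echo 'camera-motion verb found'; rc=1
  fi
  return "$rc"
}

# Hypothetical helper: check_cost <duration_s> <credits_per_second> <token_cost>
# ASSUMPTION: integer credits per second.
check_cost() {
  expected=$(( $1 * $2 ))          # registry: per_second × duration
  legacy=$(( $1 * 200 / 5 ))       # legacy: (duration/5) × 200, multiplied first to avoid truncation
  if [ "$3" -eq "$expected" ]; then
    echo "ok: ${3}cr"
  elif [ "$3" -eq "$legacy" ]; then
    echo "legacy fallback: charged ${3}cr, expected ${expected}cr"
  else
    echo "mismatch: charged ${3}cr, expected ${expected}cr"
  fi
}

lint_prompt '@Image1 slowly zooms in. No music score.' || echo 'fix the prompt first'
check_cost 12 21 480   # → legacy fallback: charged 480cr, expected 252cr
```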

## Cross-references

- Multi-product / multi-angle reference usage → `../references/multi-reference-pattern.md`
- Voice continuity across segments → `../references/voice-continuity.md`
- Music + subtitle suppression (minimal directive) → `../references/no-music-no-subtitles.md`
- Why "first frame" matters more than camera-motion verbs → `../references/first-frame-not-camera-motion.md`
- Confirmation gates before paid generation → `../references/confirmation-rules.md`
- Multi-segment UGC method → `../pipelines/ugc-video.md`
