---
slug: sora2-i2v
category: video_generate
provider: kie
status: opt-in
description: Sora 2 Image-to-Video. Cinematic single-shot model — cleaner native audio mix than Seedance, but no reference grammar (@Image1) and no audio-continuity primitive. Use ONLY when the user explicitly opts in for audio quality, OR when the brief is "cinematic single-shot" and not multi-segment UGC.
---

## When to use

- User explicitly says "Sora 2", "use Sora", or "Sora kalitesi" (Turkish for "Sora quality"); audio fidelity is the driver
- Single-shot brief with one of the three durations (4 / 8 / 12s), no multi-segment cuts needed
- Voice continuity across segments is NOT required (Sora 2 doesn't accept `audio_urls`)

Don't use it as a default substitute for Seedance R2V on multi-segment UGC: Sora 2 generates a fresh voice per call, so voice character drifts across cuts. R2V's `--reference-audio` is currently the only way to lock voice character across multiple segments.
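
These rules can be sketched as a small routing check. `pick_model` and its four arguments are hypothetical (not part of the `quickdesign` CLI), the `seedance-2.0-r2v` slug is assumed from the cross-referenced filename, and letting voice continuity override a user opt-in is an assumed precedence.

```bash
# Hypothetical helper, not a quickdesign command.
# Usage: pick_model <segments> <voice_lock yes|no> <opted_in yes|no> <cinematic yes|no>
pick_model() {
  segments=$1; voice_lock=$2; opted_in=$3; cinematic=$4

  if [ "$segments" -gt 1 ] && [ "$voice_lock" = yes ]; then
    # Only R2V can lock a voice across segments (assumed to outrank an opt-in).
    echo "seedance-2.0-r2v"   # assumed slug
  elif [ "$opted_in" = yes ]; then
    # Explicit user opt-in for audio quality.
    echo "sora2-i2v"
  elif [ "$segments" -eq 1 ] && [ "$cinematic" = yes ]; then
    # Cinematic single-shot brief.
    echo "sora2-i2v"
  else
    # Sora 2 is opt-in, so everything else falls back to R2V.
    echo "seedance-2.0-r2v"   # assumed slug
  fi
}

pick_model 1 no no yes    # sora2-i2v
pick_model 3 yes yes no   # seedance-2.0-r2v
```

When the opt-in and the continuity requirement conflict, as in the second call, tell the user about the trade-off instead of switching models silently.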

## Hard facts (live)

```bash
# Current credit cost of an 8s clip
quickdesign cost sora2-i2v -d 8
# Registry entry for this model
quickdesign video models | jq '.data[] | select(.slug=="sora2-i2v")'
```

- **Duration grid**: discrete `4`, `8`, `12` seconds only. No 5s, 6s, 9s, etc. Fit the script to one of these three lengths.
- **Cost** is `duration_lookup`, not per-second: `4s=40cr`, `8s=65cr`, `12s=95cr`. The effective rate drops with length (10, about 8.1, and about 7.9 cr/s) and is cheaper per second than Seedance 2.0 R2V at 1080p.
- **Aspect ratios and resolutions**: see the registry entry (`quickdesign video models`).
- **Native audio**: yes, generally cleaner mix than Seedance (less aggressive music bed).
- **Reference grammar**: NONE. No `@Image1`/`@Image2` labels. Single `--image` only.
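
A minimal sketch of planning against the duration grid, assuming a requested length is rounded up to the next allowed value so speech isn't cut off. `sora2_plan` is a hypothetical helper, and its prices are copied from the list above, so confirm them with `quickdesign cost` before quoting.

```bash
# Hypothetical helper, not a quickdesign command.
# Takes whole seconds; prints "<billed duration> <credits>".
# Assumption: round up to the next grid value. Prices are hard-coded and may go stale.
sora2_plan() {
  want=$1
  if   [ "$want" -le 4 ];  then echo "4 40"
  elif [ "$want" -le 8 ];  then echo "8 65"
  elif [ "$want" -le 12 ]; then echo "12 95"
  else
    # Nothing on the grid is longer than 12s.
    echo "${want}s exceeds the 12s single-call maximum" >&2
    return 1
  fi
}

sora2_plan 6   # 8 65
sora2_plan 9   # 12 95
```

A 9s script bills as 12s, so trimming one second to fit 8s saves 30cr.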

## Compact prompt skeleton

```
<scene description with subject + setting + lighting + mood>.
The person says: "<verbatim quoted speech>".
No music score. No subtitles or on-screen text.
<aspect ratio> format.
```

Note: there's no `@Image1` to lean on, so subject / setting description in the prompt does carry weight here (unlike R2V where verbose descriptions dilute the reference). Keep it descriptive but tight.
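
One way to fill the skeleton so the suppression line is never dropped is sketched here. `build_prompt`, the sample scene, and the sample speech are hypothetical, and `9:16` is an assumed aspect ratio that should be checked against the registry.

```bash
# Hypothetical helper, not a quickdesign command.
# Usage: build_prompt <scene> <speech> <aspect_ratio>
# Pass scene and speech without trailing periods; the template adds them.
build_prompt() {
  printf '%s.\n' "$1"
  printf 'The person says: "%s".\n' "$2"
  # Fixed line: suppresses the music bed and hallucinated subtitles.
  printf 'No music score. No subtitles or on-screen text.\n'
  printf '%s format.\n' "$3"
}

# Illustrative values only; 9:16 is an assumed aspect ratio.
build_prompt \
  "A barista in a green apron at a corner cafe, warm morning light, relaxed mood" \
  "Your flat white is ready" \
  "9:16"
```

The sample scene names subject, setting, lighting, and mood in one clause each, which keeps it descriptive without padding.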

## Gotchas / failure modes

1. **Less aggressive music bed than Seedance** — but it can still layer one. Keep the `No music score.` line.
2. **Subtitle hallucination** — same as Seedance, add `No subtitles or on-screen text.`
3. **No reference labels** means reference image is hint-only, not anchor — small details (shirt color, room props) sometimes reinterpret. Less reliable for product-fidelity work; for products use Seedance R2V.
4. **Voice character is fresh per call** — if you generate a 12s ad with Sora 2 and want a follow-up segment, you can't lock the voice. The follow-up must be either (a) standalone with no continuity expectation, (b) generated as a single longer Sora call, or (c) switched to Seedance R2V.
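
The prompt-level gotchas (music, subtitles, reference labels) can be caught before a paid call. A rough sketch, assuming exact-string matching on the two suppression lines is enough; `lint_prompt` is a hypothetical helper.

```bash
# Hypothetical helper, not a quickdesign command.
# Prints one line per problem and returns 1, or prints "ok" and returns 0.
# Assumption: the suppression lines appear verbatim (case-sensitive match).
lint_prompt() {
  rc=0
  case $1 in
    *"No music score."*) ;;
    *) echo "missing: No music score."; rc=1 ;;
  esac
  case $1 in
    *"No subtitles or on-screen text."*) ;;
    *) echo "missing: No subtitles or on-screen text."; rc=1 ;;
  esac
  case $1 in
    # R2V-style labels have no meaning for Sora 2.
    *@Image[0-9]*) echo "unsupported: @Image label"; rc=1 ;;
  esac
  if [ "$rc" -eq 0 ]; then echo "ok"; fi
  return "$rc"
}

# A prompt carried over from R2V: has a label, lacks the subtitle line.
lint_prompt '@Image1 waves at the camera. No music score.' || echo "fix the prompt before generating"
```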

## Cross-references

- Multi-segment voice continuity needs Seedance R2V → `./seedance-2.0-r2v.md`
- Music + subtitle suppression rules → `../references/no-music-no-subtitles.md`
- Confirmation gates before paid generation → `../references/confirmation-rules.md`
