---
slug: topaz-video-upscale
category: video_upscale
provider: fal
status: post-pipeline
description: Topaz video upscale. Run AFTER final concat to bump 720p / 1080p generation output to 1080p / 4K. Per-second pricing with optional 60fps multiplier. Don't upscale per-segment; generate segments at native resolution, concat, then upscale once.
---

## When to use

- Final concatenated video is too low-res for the delivery channel (e.g. a 1080p reel posted to a platform that prefers 4K masters)
- Source footage is older or lower-res and you want to clean it up before publishing
- Text-heavy / detail-heavy frames need extra crispness (inspect fine text afterwards; it can soften, see Gotchas)

Don't use it as a substitute for generating at 1080p in the first place. In most cases, Seedance R2V at 1080p produces a cleaner master than 720p + Topaz upscale.
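
A minimal sketch for checking whether a file is actually below the delivery target before paying for an upscale. `needs_upscale` is a hypothetical helper (not a `quickdesign` command), and it assumes the usual convention that the shorter side names the resolution (1080 for 1080p, 2160 for 4K), so portrait and landscape are treated alike.

```bash
# Hypothetical helper. Usage: needs_upscale WIDTHxHEIGHT TARGET_SHORT_SIDE
# Succeeds (exit 0) when the shorter side is below the target.
needs_upscale() {
  w=${1%%x*}                    # text before the first "x"
  h=${1#*x}; h=${h%%x*}         # text after it, minus any trailing "x"
  short=$(( w < h ? w : h ))    # assumption: shorter side names the resolution
  [ "$short" -lt "$2" ]
}

if needs_upscale 1080x1920 2160; then echo upscale; else echo skip; fi   # → upscale
if needs_upscale 1080x1920 1080; then echo upscale; else echo skip; fi   # → skip
```

To get the `WIDTHxHEIGHT` argument from a real file, use `ffprobe -v error -select_streams v:0 -show_entries stream=width,height -of csv=p=0:s=x final.mp4`.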

## Hard facts (live)

```bash
quickdesign cost topaz-video-upscale -d 24 -r 4k
quickdesign cost topaz-video-upscale -d 24 -r 4k --fps60
quickdesign video models | jq '.data[] | select(.slug=="topaz-video-upscale")'
```

- **Cost**: duration in seconds × the `per_second` rate for the chosen resolution. `720p=1cr/s`, `1080p=2cr/s`, `4k=8cr/s`.
- **60fps multiplier**: ×2 if `--fps60`. Use ONLY if downstream playback is genuinely 60fps; most social platforms play at 30fps, so the extra cost is wasted.
- **Sibling**: `bytedance-video-upscale` is similar with a different cost ladder + a `pro_multiplier`. Compare via `quickdesign cost --category video_upscale`.
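
The pricing above works out as in this rough offline sketch. `upscale_cost` is a hypothetical helper; `quickdesign cost` remains the source of truth.

```bash
# Hypothetical helper. Usage: upscale_cost SECONDS RESOLUTION [fps60]
# Rates as listed above.
upscale_cost() {
  case "$2" in
    720p)  rate=1 ;;
    1080p) rate=2 ;;
    4k)    rate=8 ;;
    *) echo "unknown resolution: $2" >&2; return 1 ;;
  esac
  mult=1
  if [ "${3:-}" = "fps60" ]; then mult=2; fi   # 60fps doubles the price
  echo $(( $1 * rate * mult ))                 # credits
}

upscale_cost 24 1080p      # → 48
upscale_cost 24 4k         # → 192
upscale_cost 24 4k fps60   # → 384
```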

## Pipeline placement

Always **run after the final concat**, not per-segment:

```bash
# generate segments at native resolution
quickdesign video generate ... -o seg1.mp4
quickdesign video generate ... -o seg2.mp4

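# list the segments in playback order for the concat demuxer
printf "file '%s'\n" seg1.mp4 seg2.mp4 > concat.txt

# concat (mux-only, no quality loss; segments must share codec parameters)
ffmpeg -f concat -safe 0 -i concat.txt -c copy final.mp4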

# upscale ONCE
quickdesign video upscale ./final.mp4 \
  --provider topaz --resolution 4k -o ./final-4k.mp4 --wait
```
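
`-c copy` only gives a clean result when the segments share the same stream parameters. A minimal pre-concat check, assuming `ffprobe` is installed; `stream_sig` and `segments_match` are hypothetical helpers, and the sketch compares only the first video stream, not audio.

```bash
# Hypothetical helper: print codec, size, pixel format and frame rate as one CSV line.
stream_sig() {
  ffprobe -v error -select_streams v:0 \
    -show_entries stream=codec_name,width,height,pix_fmt,r_frame_rate \
    -of csv=p=0 "$1"
}

# Hypothetical helper: succeed only if every file matches the first one.
segments_match() {
  first=$(stream_sig "$1") || return 1
  shift
  for f in "$@"; do
    sig=$(stream_sig "$f") || return 1
    if [ "$sig" != "$first" ]; then
      echo "mismatch: $f" >&2
      return 1
    fi
  done
  return 0
}
```

Run `segments_match seg1.mp4 seg2.mp4` before the `ffmpeg` step so a bad concat is caught before you pay to upscale it.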

Per-segment upscaling wastes ~Ncr × duration and can introduce inter-segment quality mismatches.

## Gotchas

1. **Doesn't help with motion blur / shake**: it is purely a resolution upscale. Pre-existing motion artifacts stay.
2. **Doesn't recover real detail**: it invents plausible textures from neighboring pixels. Faces hold up reasonably well; fine product detail (engraving, label text) can soften.
3. **60fps output is rarely worth the 2× cost** for short-form social. Stay at native 24/30fps unless the platform requires otherwise.
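
One way to spot softened text or invented texture is to pull the same frame from both files and compare them at equal size. A minimal sketch, assuming `ffmpeg` is installed; `compare_frame` and the output names `before.png` / `after.png` are hypothetical, and the plain Lanczos resize is only a neutral baseline, not what Topaz does.

```bash
# Hypothetical helper. Usage: compare_frame SECONDS FACTOR ORIGINAL UPSCALED
# FACTOR is the size ratio between the files (2 for 1080p -> 4K).
compare_frame() {
  # Baseline: original frame, resized with Lanczos to match the upscaled size
  ffmpeg -y -v error -ss "$1" -i "$3" -frames:v 1 \
    -vf "scale=iw*$2:ih*$2:flags=lanczos" before.png || return 1
  # Same timestamp from the upscaled file, unmodified
  ffmpeg -y -v error -ss "$1" -i "$4" -frames:v 1 after.png
}
```

For example, `compare_frame 5 2 final.mp4 final-4k.mp4` grabs the frame at 5 seconds; pick a timestamp where the label or engraving is on screen.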

## Cross-references

- UGC final concat step → `../pipelines/ugc-video.md` (final concat section)
- Subtitle post-processing (can run before or after upscale; order doesn't matter) → `../references/auto-subtitle.md`
