---
name: UGC video pipeline (canonical) — multi-segment Seedance R2V with voice-continuity audio_urls reference
description: The official method for producing talking-avatar / UGC promo videos via the QuickDesign CLI. Multi-segment Seedance 2.0 R2V calls; voice continuity is enforced by always passing segment 1's extracted audio as `--reference-audio` to all subsequent segments. Three transition styles are supported on top of voice continuity, namely plain single-reference (default, same image for every segment), angle-cut (nano-banana-2 reference edits), and framing-progression (same source image, only middle segments get explicit closer framing). Segments are concatenated with ffmpeg `-c copy`.
---

This is **the** method for talking-avatar UGC video production. Use it for any spoken-script video, regardless of total length.

## Model picker

**Default model: `seedance-2.0-r2v`** (Seedance 2.0 reference-to-video). It is the best fit for this pipeline because it's the only currently active model that supports all four primitives this method depends on:

1. Reference label syntax (`@Image1`, `@Image2`): anchors identity + setting consistency without verbose verbatim descriptions
2. Audio reference (`audio_urls`): locks voice character across multi-segment outputs without TTS chains
3. Integer duration grid 4–15s: matches natural speaking-segment lengths (up to ~30 words in 15s at 2 words per second, wps)
4. Reasonable price for iteration (~440-520 credits, cr, per 11-13s segment with audio)

When a new model that supports the same primitives lands (Seedance 3, Veo 3 with audio refs, Sora 3, etc.), update this picker to name it and call out where it diverges. Until then this whole doc assumes Seedance 2.0 R2V.
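
The duration grid and the 2 wps pace together suggest a segment length for any line of dialogue. A minimal sketch, assuming the pace holds for the chosen voice; `segment_seconds` is a hypothetical helper, not a CLI command:

```bash
# Hypothetical helper: map a word count onto the 4-15s integer grid.
# Assumption: natural pace is 2 words per second, so 30 words fill 15s.
segment_seconds() {
  words=$1
  if [ "$words" -gt 30 ]; then
    echo "too long ($words words): split into more segments" >&2
    return 1
  fi
  secs=$(( (words + 1) / 2 ))            # divide by 2, rounding up
  if [ "$secs" -lt 4 ]; then secs=4; fi  # clamp to the grid minimum
  echo "$secs"
}

segment_seconds 23   # prints 12
segment_seconds 5    # prints 4
```

Rounding up gives an odd word count half a second of slack instead of forcing a faster read.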

**Pre-flight check** (the agent should do this for non-trivial requests):

```bash
quickdesign video models | jq '.data[] | select(.slug | contains("r2v") or contains("v2v"))'
```

If `seedance-2.0-r2v` is no longer in the list, the registry has moved on. Pick the closest replacement; the rest of this pipeline still applies, and only the syntax details in `../models/seedance-2.0-r2v.md` need adjusting (or a new model card needs adding).
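
To turn the pre-flight check into a pass/fail gate, one option is to match the slug exactly and rely on the exit status. A minimal sketch, assuming the `.data[].slug` shape used by the `jq` query; `require_model` is a hypothetical helper and the demo slug list is sample input:

```bash
# Hypothetical helper: read one slug per line on stdin, succeed only on an exact match.
require_model() {
  # -x matches the whole line, -F treats the dots in the slug literally
  if grep -qxF -- "$1"; then
    echo "found: $1"
  else
    echo "missing: $1 (pick a replacement model)" >&2
    return 1
  fi
}

# Real use (needs the QuickDesign CLI and jq):
# quickdesign video models | jq -r '.data[].slug' | require_model seedance-2.0-r2v

# Demo with sample input
printf '%s\n' seedance-2.0-r2v sora2-i2v | require_model seedance-2.0-r2v
```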

**Length is NOT a reason to switch off R2V.** R2V is the universal default for UGC across the entire 4-15s grid, single- and multi-segment alike. A short single-shot script does not justify dropping to `seedance-2.0-i2v` — passing one `--reference-image` to R2V is functionally identical to passing `--image` to i2v from the user's perspective, and it preserves every primitive this pipeline depends on (`@Image1`, `--reference-audio`, multi-`--reference-image`). Going to i2v for a short clip is a downgrade with no upside.

**When to deviate from the default:**

| Situation | Use instead | Why |
|---|---|---|
| User explicitly wants Sora 2 audio quality (cinematic single-shot, 4/8/12s) | `sora2-i2v` | Native mix is cleaner; voice-continuity strategy changes (no `audio_urls` available) |
| User explicitly opts into i2v, OR `seedance-2.0-r2v` not in registry | `seedance-2.0-i2v` | Only override the universal R2V default on explicit user opt-in — never silently |
| Budget-tight, simple loop, no voice / no product fidelity needed | `kling-2.1-standard` | Cheaper but no `@Image1` refs, no `audio_urls` — single segments only |
| Already-rendered video needs new caption | `fal-auto-subtitle` | Post-processing only, see `../references/auto-subtitle.md` |
| Generated video is too low-res | `topaz-video-upscale` / `bytedance-video-upscale` | Run after final concat — see `../models/topaz-video-upscale.md` |

For full per-model gotchas / prompt skeletons / failure modes, jump to the model card:
- `../models/seedance-2.0-r2v.md` — the default; see this for prompt syntax
- `../models/sora2-i2v.md` — when audio quality is the explicit driver
- `../models/kling-3-pro.md` — budget alternative for non-spoken b-roll
- `../models/seedance-2.0-i2v.md` — almost never the right pick (here for completeness)

The method in the rest of this doc (segment planning, voice continuity, concat) is model-agnostic, even though the example commands use Seedance. The Seedance-specific details live in `../models/seedance-2.0-r2v.md`, so swapping models in the future is a localized edit.

**When more than one model is viable** for the request (e.g. user said "I want Sora 2 for the audio quality" on a ≤12s single-shot brief), don't pick silently — use the `AskUserQuestion` tool to surface the tradeoff with `seedance-2.0-r2v` marked `(Recommended)` first. Don't offer `seedance-2.0-i2v` as a default-tier alternative; only surface it if the user named it themselves. See `../references/confirmation-rules.md#use-askuserquestion-for-structured-choice-gates` for the exact pattern.

## Method

1. **Plan the segments.** Count script words. Each Seedance 2.0 segment is an integer 4-15s long; at a natural 2 wps pace, a full 15s segment fits ~30 words. Divide the script at sentence/beat boundaries so each segment lands tight (no padding). The final segment may be shorter (e.g. 8s for a punchy CTA).

2. **Pick a transition style:**

   **(a) Plain talking-head UGC (DEFAULT)** for service explainers, creator selfie content, casual reviews. **Single reference image** for every segment. No image edits, no angle changes. Voice continuity is locked via `--reference-audio` (Seg 1 audio → Segs 2..N). Each segment's prompt describes its own action beat; Seedance produces natural variation (gesture, gaze drift, micro-pose) from the same anchor, which is enough for cuts to feel intentional in casual UGC. Cost: 0 image edits, just N× R2V.

   **(b) Angle-cut transitions** — for podcast / editorial / cinematic / multi-shot storytelling. Use when content has deliberate visual beats benefiting from angle changes (wide-front → 3/4 side → close mid-shot front), or when the user explicitly asks for "different angles". Generate angle-shifted reference images via nano-banana-2 for Segs 2..N. Cost: ~24cr per edit at 2K (default) or ~48cr at 4K (when product detail matters).

   **(c) Framing-progression transitions**: opt-in only. Same source image for every segment; only the middle segment(s) get an explicit "Medium close-up framing" line. Use when the user wants a zoom-in/out feel without image edits.

   ### Decision rule

   - User says "plain UGC" / "talking head" / "service explainer" / casual creator selfie → **(a) single ref**.
   - User says "podcast" / "cinematic" / "editorial" / "different angles" / "ikinci açı" → **(b) angle-cut**.
   - Reference image visually carries scene-narrative weight (editorial pose, prop interaction, dramatic lighting) → **(b) angle-cut** likely better even if user didn't say so explicitly; surface the choice in the plan summary so they can switch.
   - State change required (mouth empty when source has crystal, etc.) → must use per-segment image edits regardless of style.

   **Don't write camera-motion verbs in any prompt** ("slowly zooms in", "pulls back", "static hold"). Seedance produces natural micro-motion (breathing, head turns, gestures) on its own. See `../references/first-frame-not-camera-motion.md`.

3. **Decide per-segment reference images** based on what each segment NEEDS visually vs. what the source reference shows. See `../references/narrative-arc.md` for the full decision tree. Quick version per segment:
   - **Pure talking-head, no state change** → reuse source reference, 0 edits.
   - **Style (b) angle-cut** → generate an angle-shifted reference via nano-banana-2 (~24cr each at 2K).
   - **Significant state change vs. source** (e.g. mouth empty when source shows mouth full, glasses off when source shows them on) → **MUST generate a state-matched reference via nano-banana-2** for that segment. The reference image overrides action-description "mouth is now empty" wording — verified empirically. Without a matched reference, expect visible state breaks at cuts.
   - **Borderline / ambiguous** → ASK the user before burning credit. Surface as a one-line question in the plan summary.

   For nano-banana-2 edit prompts:
   - **Use edit-style verbs, not compose-style.** `Edit @Image1: ...` not `Compose a vertical 9:16 frame...`. The compose form regenerates a fresh AI-look image and loses the avatar's lighting + grain + lo-fi authenticity. See `../references/avatar-edit-not-regenerate.md` for the verb library + setting-lock principle.
   - Pin identity: "Same person, same outfit, same setting, same lighting, same props."
   - State only the change: "Now without the crystal in mouth — mouth is closed and relaxed" / "3/4 side profile from the right" / "looking surprised, eyes wider".
   - Don't re-list scene elements the reference already shows; nano-banana-2 re-paints them and drift accumulates.
   - Strip quality-upgrade words from the prompt: "photo-realistic" / "studio quality" / "8K" trigger a full regeneration instead of an edit. For UGC, "match the lighting and grain of @Image1" is the right anchor.
   - Verify identity preservation before submitting the segment — re-generate the edit if the face drifted.

   **Resolution rule:**
   - **Default `--resolution 2K`** for talking-head / selfie / lifestyle (model is focal point). 1K leaves Seedance no headroom for clean 1080p output.
   - **Use `--resolution 4K`** when the video integrates a **product** (model holding/wearing/showcasing a specific product where label/texture/detail matters).
   - Cost ladder: 1K ≈ 12cr, 2K ≈ 24cr, 4K ≈ 48cr per edit.

4. **Generate Segment 1 first (sequential).** Standard Seedance R2V with native audio:
   ```bash
   quickdesign video generate \
     --provider seedance \
     --reference-image <seg1-ref.png> \
     --aspect-ratio 9:16 --duration <Ns> --resolution 1080p \
     --wait -o <seg1.mp4> \
     -p '<prompt using @Image1 reference syntax>'
   ```

   **Prompt syntax — use `@Image1` references, not verbatim identity descriptions.** See `../models/seedance-2.0-r2v.md` for the full rule + reference grammar. Standard skeleton:
   ```
   @Image1 in the same exact setting throughout.
   <one-sentence action/state for this segment>.
   He/She/The person says: "<verbatim quoted speech>".
   No music score. No subtitles or on-screen text.
   Vertical 9:16 format.
   ```

   `--generate-audio` is on by default. The "in the same exact setting throughout" pin handles location continuity. Keep the two suppression sentences (no music, no subtitles) minimal, and don't enumerate the ambient sounds you want. See `../references/no-music-no-subtitles.md`.

   **🛑 Seg-1 visual-approval gate (HARD STOP — applies to multi-segment plans).** After Seg 1 renders, do NOT proceed to audio extraction or Segs 2..N. Voice continuity locks Seg 1's audio into every subsequent segment, so a wrong voice / wrong avatar identity / mispronounced word / off-brand framing in Seg 1 multiplies the wasted spend by N. Single-segment plans skip this gate.

   The flow:
   1. Surface Seg 1's video URL in the chat (the `--wait -o <seg1.mp4>` step prints the public URL).
   2. Call `AskUserQuestion` with options:
      - **Looks right — render Segs 2..N** *(Recommended if Seg 1 is clean)*
      - **Re-render Seg 1** (tweak prompt, reference, duration, or quoted speech)
      - **Cancel the multi-segment plan**
   3. Only on "Looks right" → continue to step 5 (audio extract) and step 6 (parallel fan-out).

   This gate is NOT skipped or shortened in auto mode. A flaw in Seg 1 costs the same N× spend regardless of how patient the user is. See SKILL.md cardinal rule #9.

5. **Extract Segment 1's audio** for voice continuity:
   ```bash
   quickdesign video extract-audio <seg1.mp4> -o <seg1-audio.mp3>
   # OR raw ffmpeg fallback:
   # ffmpeg -y -i <seg1.mp4> -vn -acodec libmp3lame -q:a 2 <seg1-audio.mp3>
   ```
   Mandatory whenever there's more than one segment. Single-segment videos skip this step.

6. **Generate Segments 2..N in PARALLEL**, each with `--reference-audio` set to seg1-audio.mp3:
   ```bash
   # --reference-image: edited image for angle-cut, same original for single-ref
   # --reference-audio: MANDATORY, this is the voice-continuity anchor
   quickdesign video generate \
     --provider seedance \
     --reference-image <segN-ref.png> \
     --reference-audio <seg1-audio.mp3> \
     --aspect-ratio 9:16 --duration <Ns> --resolution 1080p \
     --wait -o <segN.mp4> \
     -p '<@Image1 + action + dialogue + no-music + no-subs + 9:16>'
   ```
   Each parallel call is one Seedance API hit — no TTS, no voice-clone, no lipsync overlay. Voice match happens natively inside Seedance.

7. **Concatenate.** Every segment shares the same resolution / fps / codec / audio params (1080×1920, 24fps, H.264, AAC), so concat is mux-only with no re-encode and zero quality loss:
   ```bash
   quickdesign video concat <seg1.mp4> <seg2.mp4> <segN.mp4> -o <final.mp4>
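   # OR raw ffmpeg fallback. Use absolute paths in the list: the concat demuxer
   # resolves relative entries against the list file's directory (/tmp here).
   # printf "file '<seg1.mp4>'\nfile '<seg2.mp4>'\n…\n" > /tmp/concat.txt
   # ffmpeg -y -f concat -safe 0 -i /tmp/concat.txt -c copy <final.mp4>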
   ```

   If a segment was forced to a different resolution (e.g. a 720p fallback on credit shortage), stream copy no longer applies: scale every input to the same size and join them with ffmpeg's `concat` filter, which re-encodes.
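
Step 1's split at sentence boundaries can be drafted mechanically. A minimal sketch using greedy packing, assuming the script has one sentence per line; `pack_segments` and the sample sentences are hypothetical:

```bash
# Hypothetical helper: greedily pack sentences (one per stdin line) into segments.
# Arg 1 is the word budget per segment (default 30). Output: <words><TAB><text>.
pack_segments() {
  awk -v max="${1:-30}" '
    NF == 0 { next }                               # skip blank lines
    count > 0 && count + NF > max {                # next sentence would overflow
      print count "\t" seg; seg = ""; count = 0
    }
    { seg = (count == 0 ? $0 : seg " " $0); count += NF }
    END { if (count > 0) print count "\t" seg }    # flush the final segment
  '
}

# Demo with a small budget of 8 words: yields an 8-word and a 4-word segment
printf '%s\n' 'This serum changed my routine.' 'It absorbs fast.' 'Tap the link today.' \
  | pack_segments 8
```

Greedy packing ignores story beats, so treat the output as a first draft. A single sentence longer than the budget comes out as its own over-budget segment and needs a manual split.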
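
Step 3's edit-prompt rules (edit verb, identity pin, state only the change, no quality-upgrade words) and the resolution rule fit in two small functions. A minimal sketch; `edit_prompt` and `edit_resolution` are hypothetical helpers, and the rejected-word list covers only the terms named in step 3:

```bash
# Hypothetical helper: wrap a one-line change in the edit-style skeleton.
edit_prompt() {
  change=$1
  # Reject wording that step 3 says triggers a regeneration instead of an edit
  if printf '%s\n' "$change" | grep -qiE '^compose|photo-?realistic|studio quality|8k'; then
    echo "rejected: regeneration trigger in change text" >&2
    return 1
  fi
  printf 'Edit @Image1: %s. %s %s\n' "$change" \
    'Same person, same outfit, same setting, same lighting, same props.' \
    'Match the lighting and grain of @Image1.'
}

# Hypothetical helper: 4K when a product is featured, otherwise the 2K default.
edit_resolution() {
  case $1 in
    product) echo 4K ;;
    *)       echo 2K ;;
  esac
}

edit_prompt '3/4 side profile from the right'
edit_resolution talking-head   # prints 2K
```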
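
Step 4's prompt skeleton is easy to break by hand, because an apostrophe in the dialogue ends a single-quoted `-p '...'` argument early. A minimal sketch that fills the skeleton instead; `segment_prompt` and the sample action/dialogue are hypothetical:

```bash
# Hypothetical helper: print the five-line skeleton for one segment.
# Arg 1: one-sentence action (no trailing period). Arg 2: verbatim speech.
segment_prompt() {
  action=$1
  speech=$2
  printf '%s\n' \
    '@Image1 in the same exact setting throughout.' \
    "$action." \
    "The person says: \"$speech\"." \
    'No music score. No subtitles or on-screen text.' \
    'Vertical 9:16 format.'
}

segment_prompt 'She lifts the mug and smiles' "It's my favorite part of the day"
```

Passing the result as `-p "$(segment_prompt "$action" "$speech")"` keeps apostrophes and inner quotes intact as a single argument.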
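
Step 6's fan-out can run as background jobs, with each output file checked before concat. A minimal sketch reusing the step 6 flags; `render_rest` and the per-segment file layout (`segN-ref.png`, `segN.dur`, `segN.prompt`, `segN.log`) are assumptions:

```bash
# Hypothetical helper: render Segs 2..N in parallel, then count missing outputs.
# Assumed layout: segN-ref.png, segN.dur (the --duration value), segN.prompt.
render_rest() {
  total=$1
  n=2
  while [ "$n" -le "$total" ]; do
    quickdesign video generate \
      --provider seedance \
      --reference-image "seg${n}-ref.png" \
      --reference-audio seg1-audio.mp3 \
      --aspect-ratio 9:16 --duration "$(cat "seg${n}.dur")" --resolution 1080p \
      --wait -o "seg${n}.mp4" \
      -p "$(cat "seg${n}.prompt")" > "seg${n}.log" 2>&1 &
    n=$((n + 1))
  done
  wait                              # block until every background job ends

  missing=0
  n=2
  while [ "$n" -le "$total" ]; do
    [ -s "seg${n}.mp4" ] || missing=$((missing + 1))
    n=$((n + 1))
  done
  echo "missing: $missing"
  [ "$missing" -eq 0 ]              # return status gates the concat step
}

# Usage after the Seg-1 gate is approved:
# render_rest 3 && quickdesign video concat seg1.mp4 seg2.mp4 seg3.mp4 -o final.mp4
```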
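
Step 7's stream copy is only safe when segment parameters really match, which `ffprobe` can confirm up front. A minimal sketch; `stream_signature` and `can_stream_copy` are hypothetical helpers, and the compared fields are an assumed subset (codec, size, frame rate, sample rate, channels):

```bash
# Hypothetical helper: one-line summary of a file's stream parameters.
stream_signature() {
  ffprobe -v error \
    -show_entries stream=codec_type,codec_name,width,height,r_frame_rate,sample_rate,channels \
    -of csv=p=0 "$1" | tr '\n' ';'
}

# Hypothetical helper: succeed only if every file matches the first one.
can_stream_copy() {
  first=$(stream_signature "$1")
  [ -n "$first" ] || return 1       # first file unreadable
  shift
  for f in "$@"; do
    if [ "$(stream_signature "$f")" != "$first" ]; then
      echo "mismatch: $f" >&2
      return 1
    fi
  done
  return 0
}

# Usage:
# can_stream_copy seg1.mp4 seg2.mp4 seg3.mp4 || echo "re-encode with the concat filter"
```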
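
For the mixed-resolution case in step 7, the `concat` filter needs every video input at the same size. A minimal sketch that builds the filter graph, assuming all segments are 9:16 (so scaling to 1080×1920 doesn't distort) and each has one audio stream; `concat_filter` is a hypothetical helper and `-crf 18` is an assumed quality setting:

```bash
# Hypothetical helper: print a -filter_complex graph for N inputs.
concat_filter() {
  n=$1
  i=0
  scales=""
  pads=""
  while [ "$i" -lt "$n" ]; do
    # Normalize size, pixel aspect ratio, and frame rate per input
    scales="${scales}[${i}:v]scale=1080:1920,setsar=1,fps=24[v${i}];"
    # concat expects pads interleaved per segment: video, then audio
    pads="${pads}[v${i}][${i}:a]"
    i=$((i + 1))
  done
  printf '%s%sconcat=n=%s:v=1:a=1[v][a]\n' "$scales" "$pads" "$n"
}

concat_filter 2

# Usage (-crf 18 is an assumed quality setting):
# ffmpeg -y -i seg1.mp4 -i seg2.mp4 -filter_complex "$(concat_filter 2)" \
#   -map '[v]' -map '[a]' -c:v libx264 -crf 18 -c:a aac final.mp4
```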

## Why this beats legacy TTS+lipsync chains

- **Native audio per segment** — Seedance generates dialogue audio matching the quoted speech in the prompt, lip-synced inside the segment. No separate TTS + lipsync.
- **Voice continuity via `audio_urls` reference**: Seg 1's extracted audio is passed as `--reference-audio` to Segs 2..N, so Seedance natively matches the voice character across all segments. In validation, zero-crossing rate (ZCR) stayed within ~0.001 of the Seg 1 baseline.
- **Cost**: angle-cut style is 3× R2V + 2× image edit ≈ 1500cr for a ~36s 3-act promo. Single-ref style is 3× R2V ≈ 1450cr (no image edits).
- **Speed**: only Seg 1 is sequential (audio dependency); Segs 2..N are independent and run in parallel. Total wall time ≈ Seg 1 time + longest parallel segment + concat (~6-8 min for 36s of output).
- **Visual coherence** — angle/framing changes are intentional cinematography. Cuts feel like director's choice. Voice character stays one person throughout.
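
The cost figures can be reproduced from the per-segment prices. A rough sketch, using the linear ~40cr per second at 1080p R2V (440cr / 11s, 520cr / 13s; see `../references/script-and-duration.md`); `estimate_credits` is a hypothetical helper:

```bash
# Hypothetical helper: total seconds, number of image edits, credits per edit.
# R2V at 1080p costs ~40cr per second.
estimate_credits() {
  echo $(( $1 * 40 + $2 * $3 ))
}

estimate_credits 36 0 0    # single-ref: prints 1440
estimate_credits 36 2 24   # angle-cut, 2K edits: prints 1488
estimate_credits 36 2 48   # angle-cut, 4K product edits: prints 1536
```

At this rate image edits are a small share of the total, so re-rendered segments dominate any overrun.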
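
The zero-crossing rate (ZCR) comparison can be approximated locally as a voice-drift spot check. A minimal sketch, assuming ZCR means sign changes per adjacent sample pair on a mono downmix and a little-endian host; the original validation setup may differ, and `zcr` / `audio_zcr` are hypothetical helpers:

```bash
# Hypothetical helper: read whitespace-separated samples, print crossings / (samples - 1).
zcr() {
  awk '
    { for (i = 1; i <= NF; i++) {
        s = ($i >= 0)                     # 1 for non-negative, 0 for negative
        if (n > 0 && s != prev) c++       # sign flipped since the previous sample
        prev = s; n++
    } }
    END { if (n > 1) printf "%.4f\n", c / (n - 1) }
  '
}

# Hypothetical helper: decode to mono 16-bit PCM, dump as integers, measure.
# Assumption: little-endian host, so od reads s16le samples correctly.
audio_zcr() {
  ffmpeg -nostdin -v error -i "$1" -vn -ac 1 -f s16le - | od -An -v -td2 | zcr
}

echo "100 -50 -20 30 40" | zcr   # 2 crossings over 4 pairs, prints 0.5000
# Usage: for f in seg1.mp4 seg2.mp4 seg3.mp4; do audio_zcr "$f"; done
```

ZCR is a coarse signal that also shifts with the words spoken, so it supplements listening rather than replacing it.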

## What NOT to do

- Don't propose any TTS + voice-clone + lipsync chain — retired in this skill. Use `audio_urls` instead.
- **Don't skip the `--reference-audio` step on multi-segment videos.** It's not optional — Seedance picks a different voice per call without it; cuts sound like 2-3 different people.
- Don't try to fit >30 words into a single Seedance segment — pacing collapses to chipmunk speed.
- Don't change wardrobe / setting / lighting between segments. Change only the angle / framing / facial expression, plus any state change the script requires (step 3). Anything else breaks visual continuity.
- Don't write camera-motion verbs in segment prompts. Describe the **first-frame composition** instead, or omit framing entirely on segments that should match the reference image's natural framing.
- Don't skip the identity check on angle-shifted reference images — nano-banana-2 occasionally drifts the face on hard angle changes; regenerate the edit before sending it to Seedance.
- **Don't use a "still life" reference for the closer segment.** If the reference shows the subject already in their final pose (lying down, fully relaxed, hands at sides), Seedance has nowhere to go — produces 11s of frozen output. Action-loaded references (subject mid-gesture) + motion-verb action lines give the closer life.
- **Don't use "last-frame-as-first-frame continuation" between segments.** PNG extraction is a re-encode → degraded color/sharpness; Seedance i2v then renders new video on top → compounded loss. Use angle-shifted nano-banana-2 reference instead.
