---
name: Auto-subtitle — burned-in karaoke captions via fal-ai/workflow-utilities/auto-subtitle
description: For burned-in captions on UGC ad content, ALWAYS run `quickdesign video subtitle` AFTER generation. The endpoint runs ElevenLabs ASR on the actual audio (word-level timing) and renders styled captions with libass, so the text is transcribed rather than invented and the styling is customizable. Never let Seedance burn its own subtitles via the prompt, because those are hallucinated, baked into the pixels, and don't match the audio.
---

## When to use

Add subtitles in post-production whenever the user wants:
- Burned-in captions on UGC, TikTok, or Reels content
- Karaoke-style word-by-word highlights
- Transcription in a non-English language, with custom font / color styling
- A text overlay that matches the spoken audio word for word

**NEVER** let Seedance burn captions via the prompt. Its prompt-derived subtitles are hallucinated (partial sentences, paraphrased words, wrong timing). The dedicated subtitle endpoint runs real ASR on the generated audio, so caption text and timing come from what is actually spoken.

## CLI usage

```bash
# Default: TikTok-style, English, single-word karaoke highlight
quickdesign video subtitle ./final.mp4 -o ./final-subbed.mp4 --wait

# Different style + language
quickdesign video subtitle ./final.mp4 \
  --style minimal \
  --language tr \
  -o ./final-tr-subbed.mp4 --wait

# Style override (preset + custom flags)
quickdesign video subtitle ./final.mp4 \
  --style tiktok \
  --font Poppins \
  --highlight-color cyan \
  --words-per-line 2 \
  -o ./final-custom.mp4 --wait
```

## Style presets

The `--style <preset>` flag selects a baseline; each explicit override flag replaces only its own field and leaves the rest of the preset unchanged.

| Preset | Font | Size (px) | Weight | Color | Highlight | Stroke (px, color) | Position + y-offset (px) | Words/line | Animation | Use case |
|---|---|---|---|---|---|---|---|---|---|---|
| `default` (default) | Montserrat | **65** | bold | white | yellow | 2 black | bottom +60 | **5** | on | Balanced, readable, works for most content |
| `tiktok` | Montserrat | 100 | bold | white | purple | 3 black | bottom +75 | **1** | on | UGC creator content, vertical reels, single-word pop |
| `minimal` | Inter | 60 | normal | white | white (none) | 1 black | bottom +50 | **8** | off | Editorial, brand ad, professional |
| `karaoke` | Montserrat | 80 | bold | white | yellow | 2 black | center 0 | **3** | on | Music / lyric content |
| `reels-pop` | Bebas Neue | 110 | black | yellow | red | 4 black | center -50 | **1** | on | Punchy hook content, attention-grab |
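
A minimal sketch of the precedence rule for one field, words per line. The values come from the preset table; the `words_per_line` helper is hypothetical and is not how the CLI is necessarily implemented.

```bash
# Hypothetical helper (not part of the CLI).
# Usage: words_per_line <preset> [override]
words_per_line() {
  # An explicit --words-per-line value wins over the preset.
  if [ -n "${2:-}" ]; then
    echo "$2"
    return 0
  fi
  # Otherwise use the preset's baseline value.
  case "$1" in
    default)          echo 5 ;;
    tiktok|reels-pop) echo 1 ;;
    minimal)          echo 8 ;;
    karaoke)          echo 3 ;;
    *) echo "unknown preset: $1" >&2; return 1 ;;
  esac
}

words_per_line tiktok     # prints 1
words_per_line tiktok 2   # prints 2
```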

## Override flags (apply on top of preset)

```
--language <code>          en | tr | es | fr | de | ... (or 3-letter ISO)
--font <name>              Any Google Font name (Montserrat, Inter, Poppins, Bebas Neue, etc.)
--font-size <n>            px
--font-weight <w>          normal | bold | black
--color <c>                white | black | red | green | blue | yellow | orange | purple | pink | brown | gray | cyan | magenta
--highlight-color <c>      same color enum
--stroke-width <n>         px (0 = no outline)
--stroke-color <c>         outline color
--background-color <c>     same enum + 'none' / 'transparent'
--background-opacity <n>   0.0–1.0
--position <p>             top | center | bottom
--y-offset <n>             vertical px (positive = down)
--words-per-line <n>       1 = single-word (TikTok), 3 = phrase, 8-12 = full sentence
--no-animation             Disable bounce-in animation
```
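
Color flags take a fixed set of names, so a user-supplied color is worth checking before the call. A minimal sketch; `is_valid_color` and `is_valid_background` are hypothetical helpers, not CLI commands.

```bash
# Hypothetical helper: succeeds if $1 is in the color enum.
is_valid_color() {
  case "$1" in
    white|black|red|green|blue|yellow|orange|purple|pink|brown|gray|cyan|magenta) return 0 ;;
    *) return 1 ;;
  esac
}

# Hypothetical helper: --background-color also accepts none / transparent.
is_valid_background() {
  case "$1" in
    none|transparent) return 0 ;;
    *) is_valid_color "$1" ;;
  esac
}

is_valid_color cyan && echo "cyan: ok"                # prints cyan: ok
is_valid_color teal || echo "teal: not in the enum"   # prints teal: not in the enum
```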

## Cost

fal.ai charges $0.03 per minute of source video. We bill **1 credit per second** at our standard rate (60cr/min, ~50% margin), with a 20cr minimum per call to cover infra overhead.

| Source duration | Cost (cr) |
|---|---|
| 8s | 20 (min) |
| 15s | 20 (min) |
| 30s | 30 |
| 44s | 44 |
| 60s | 60 |
| 90s | 90 |
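
The table reduces to "seconds, floored at 20". A minimal sketch for estimating the cost; `subtitle_cost` is a hypothetical helper.

```bash
# Hypothetical helper. Usage: subtitle_cost <duration_seconds>
subtitle_cost() {
  awk -v d="$1" 'BEGIN {
    c = d + 0            # 1 credit per second
    if (c < 20) c = 20   # 20cr minimum per call
    print c
  }'
}

subtitle_cost 8      # prints 20
subtitle_cost 44     # prints 44
subtitle_cost 36     # prints 36
```

For a local file, `ffprobe -v error -show_entries format=duration -of csv=p=0 ./final.mp4` prints the duration in seconds to pass in.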

## How to apply

1. **Default flow**: generate the video clean (no Seedance subtitles, per the `no-music-no-subtitles.md` rule), then run `quickdesign video subtitle` on the final concatenated output.

2. **Multi-segment UGC pipelines**: subtitle the FINAL concatenated video, NOT each individual segment. This keeps timing continuous, with no caption restart at segment cuts.

3. **Style picking**:
   - User says nothing specific about style → omit `--style` (uses `default`: 5 words/line, font 65, bottom-positioned, yellow highlight). Good baseline for talking-head, narration, mixed content.
   - User says "TikTok-style" / "creator selfie" / "single word pop" → `--style tiktok`.
   - User says "clean", "professional", "minimal", "editorial" → `--style minimal`.
   - User says "music video", "lyric video", "karaoke" → `--style karaoke`.
   - User says "punchy", "attention grab", "hook style", "viral" → `--style reels-pop`.
   - User specifies custom font / color / size → apply preset + override flags.

4. **Language**: always specify `--language` for non-English content; the default is `en`. Common codes: `tr`, `es`, `fr`, `de`, `it`, `pt`, `nl`, `ja`, `zh`, `ko`. Any 2-letter or 3-letter ISO code is accepted.

5. **Duration**: auto-detected via `ffprobe` for local files. For remote URLs, pass `--duration-seconds <n>` explicitly.

6. **Plan summary**: list subtitling as a separate cost line:
   > "Plan: 3-segment UGC video (Seedance R2V) → 1500cr + auto-subtitle on final 36s concat → 36cr. Total: 1536cr. OK?"

## What NOT to do

- ❌ Don't let Seedance burn its own subtitles via the prompt. Always include the `No subtitles, no captions, no on-screen text overlays` line in every Seedance prompt (per `no-music-no-subtitles.md`).
- ❌ Don't subtitle each segment of a multi-segment video individually. Subtitle the final concat for continuous timing.
- ❌ Don't set `--words-per-line 1` with the `minimal` style. It defeats the preset's full-sentence look; single-word captions are a `tiktok` style choice.
- ❌ Don't pass a font name that isn't on Google Fonts to `--font`; fal pulls from fonts.google.com only. If the user wants a custom font, fall back to a similar Google Font.
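
One way to enforce the Seedance prompt rule is to append the required line whenever it is missing. A minimal sketch; `ensure_no_subs` and the sample prompt are hypothetical, and placing the line at the end of the prompt is an assumption.

```bash
NO_SUBS='No subtitles, no captions, no on-screen text overlays'

# Hypothetical helper: print the prompt, appending the required line only if absent.
# Assumption: the line goes at the end of the prompt.
ensure_no_subs() {
  case "$1" in
    *"$NO_SUBS"*) printf '%s\n' "$1" ;;
    *)            printf '%s\n%s\n' "$1" "$NO_SUBS" ;;
  esac
}

# Hypothetical prompt; prints it followed by the no-subtitles line.
ensure_no_subs "Creator holds the product and speaks to camera."
```

The check is idempotent: running it on a prompt that already has the line leaves the prompt unchanged.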

## Pipeline integration (future)

To produce a full captioned UGC ad in one command, the `--auto-subtitle <style>` flag on `video generate` will run auto-subtitle after the final concat, and `--no-auto-subtitle` will opt out. (Status: planned, not yet shipped at time of writing.)
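
Until that flag ships, the concat-then-subtitle chain can be run by hand. A minimal sketch, assuming ffmpeg's concat demuxer does the join (the pipeline's own concat step may differ), all segments share codec parameters, and segment paths are relative with no single quotes. `concat_and_subtitle`, `RUN`, and the segment file names are hypothetical.

```bash
# Hypothetical helper. Usage: concat_and_subtitle <style> <segment>...
# Set RUN=echo (hypothetical switch) to print the commands instead of running them.
concat_and_subtitle() {
  style=$1
  shift
  list=$(mktemp)
  # Assumption: relative paths without single quotes. They are made absolute
  # because the concat demuxer resolves paths relative to the list file.
  for seg in "$@"; do
    printf "file '%s'\n" "$PWD/$seg"
  done > "$list"
  # Assumption: segments share codec parameters, so stream copy is safe.
  # The subtitle step runs once, on the joined file, only if the concat succeeds.
  ${RUN:-} ffmpeg -y -f concat -safe 0 -i "$list" -c copy final.mp4 &&
    ${RUN:-} quickdesign video subtitle ./final.mp4 --style "$style" -o ./final-subbed.mp4 --wait
  rc=$?
  rm -f "$list"
  return "$rc"
}

# Dry run: prints the ffmpeg command, then the quickdesign command.
RUN=echo
concat_and_subtitle tiktok seg1.mp4 seg2.mp4 seg3.mp4
```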
