---
name: Edit the avatar, don't regenerate it — preserve the source's authenticity
description: When the user supplies an avatar (selfie, lifestyle photo, portrait) and the setting doesn't change, prompt the image-edit model to MODIFY the source rather than COMPOSE a fresh frame. Compose-style prompts ("compose a single photo-realistic frame...", "generate a UGC creator selfie...") cause banana / Gemini Flash Image to render a new image inspired by the avatar — losing the source's lighting, grain, and lo-fi authenticity. Edit-style prompts ("edit @Image1 to add...", "preserve every pixel of @Image1 except [region]") nudge the model toward in-place modification.
---

When the user uploads a creator selfie, portrait, or avatar reference for a UGC video, you have two ways to ask `nano-banana-2` ("banana" for short) to add a product, change the pose, or modify a state:

| Prompt style | What banana does | Effect on output |
|---|---|---|
| **Compose-style** ("Compose a vertical 9:16 UGC selfie frame using two references...") | Renders a fresh image inspired by the references | A new image with an AI-rendered look. The source's lighting, grain, and lo-fi authenticity are gone. Identity is preserved, but the result feels polished and synthetic. |
| **Edit-style** ("Edit @Image1: add a sneaker held in her right hand. Keep everything else identical.") | Modifies the source pixels and changes only the requested region | The source's lighting, grain, color cast, slight blur, and "phone selfie" quality are preserved. Output looks like the user edited their own photo. |

For UGC ads where the appeal is *real-creator authenticity*, **edit-style is the correct default**. Compose-style is a regression because it throws that authenticity away.
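
One way to make edit-style the default is to never hand-write the opening verb. A minimal sketch, assuming prompts are assembled as plain strings before submission; `edit_prompt` is a hypothetical helper (not part of any banana or QuickDesign API) that reproduces the edit-style wording from the table:

```python
def edit_prompt(change: str, source: str = "@Image1") -> str:
    """Hypothetical helper: wrap ONE local change in edit-style wording."""
    # Drop a trailing period so the template never produces "..".
    change = change.strip().rstrip(".")
    return f"Edit {source}: {change}. Keep everything else identical."


print(edit_prompt("add a sneaker held in her right hand"))
# Edit @Image1: add a sneaker held in her right hand. Keep everything else identical.
```

The caller supplies only what is new, so there is no slot in which to describe a fresh scene.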

## When to use each

**Edit-style — DEFAULT for UGC:**
- Avatar reference is a real creator selfie / lifestyle photo
- Setting doesn't change between source and segment
- Only ONE local change is needed (held product, pose change, state change)
- User wants the output to look like a real social post, not an AI-generated render

**Compose-style — only when you NEED a new frame:**
- The setting must change ("she's now in a kitchen, not a bedroom")
- Multiple simultaneous changes are needed (outfit + pose + setting + lighting)
- Source is so far from the target composition that editing isn't viable (e.g., source is a portrait, target is full-body)
- User explicitly asks for a "polished" / "studio" look

If you find yourself writing a compose-style prompt because the change feels too big to edit, ask whether you actually need a fresh frame or whether you could break the change into smaller edits across segments instead.
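
The two lists above can be read as a small decision rule. A rough sketch, assuming the request has already been summarized into a few flags; `EditRequest`, its field names, and the `"split"` outcome label are hypothetical names chosen for illustration:

```python
from dataclasses import dataclass


@dataclass
class EditRequest:
    """Hypothetical summary of what a segment needs from the avatar."""
    setting_changes: bool = False      # e.g. bedroom -> kitchen
    framing_unreachable: bool = False  # e.g. portrait source, full-body target
    wants_polished_look: bool = False  # user asked for "polished" / "studio"
    local_changes: int = 1             # held product, pose change, state change
    can_split: bool = True             # changes can be spread across segments


def choose_style(req: EditRequest) -> str:
    """Return "edit", "split" (several smaller edits), or "compose"."""
    # Any of these means a new frame is genuinely required.
    if req.setting_changes or req.framing_unreachable or req.wants_polished_look:
        return "compose"
    # Several changes at once: prefer smaller edits before giving up on the source.
    if req.local_changes > 1:
        return "split" if req.can_split else "compose"
    return "edit"


print(choose_style(EditRequest()))                      # edit
print(choose_style(EditRequest(local_changes=3)))       # split
print(choose_style(EditRequest(setting_changes=True)))  # compose
```

The field defaults describe the common UGC case, so compose-style has to be opted into explicitly.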

## Verb library

❌ **Compose-style triggers** (avoid for UGC unless setting changes):
- "Compose a vertical 9:16 frame..."
- "Generate a UGC creator selfie video frame..."
- "Create an image of..."
- "Render a scene where..."
- "Produce a photo-realistic..."
- "Build a composition..."
- "Photo-realistic Instagram/TikTok creator clip aesthetic" (this phrase ALONE causes regen — banana re-renders to match its idea of "TikTok aesthetic")

✅ **Edit-style triggers** (DEFAULT):
- "Edit @Image1 to add..."
- "Modify @Image1 by adding..."
- "Take @Image1 as-is and only change..."
- "Preserve every pixel of @Image1 except for..."
- "Keep @Image1 unchanged. Add..."
- "Same exact image as @Image1, but with..."

## Quality / grain preservation

When it regenerates, banana tends to "improve" the image: it bumps perceived sharpness, adds professional studio lighting, smooths skin, and removes phone-selfie tells. For UGC, this kills the authenticity that makes the ad work.

**Don't add quality-upgrade words:**
- ❌ "Photo-realistic" / "high-resolution" / "8K" / "high definition" / "studio quality" / "professional photography"
- ❌ "Sharp focus" / "perfect lighting" / "magazine cover quality"

**Do anchor the source's vibe:**
- ✅ "Match the lighting, grain, and casual phone-selfie quality of @Image1 exactly"
- ✅ "Preserve the existing photographic quality and color cast of @Image1"
- ✅ "Lo-fi creator-selfie aesthetic — same as @Image1"

## Setting-lock principle

If the segment takes place in the same setting as the source avatar, **don't re-list scene tokens in the prompt**. Banana reads "cream walls, plant in corner, framed art on the wall, soft natural daylight" as a fresh scene description and re-paints those elements, even when the source already shows them. Each re-paint moves the frame further from the source, and that drift accumulates.

✅ Right (setting locked to source):
```
Edit @Image1 to add a beige low-top sneaker matching @Image2 EXACTLY,
held with both hands at chest level. Keep the room, lighting, outfit,
hair, makeup, jewelry, and pose framing unchanged from @Image1.
```

❌ Wrong (re-painting the setting):
```
Compose a single photo-realistic vertical 9:16 UGC creator selfie video frame.
@Image1 is the woman — keep her face... Scene: a casual cozy bedroom or small
living room, soft natural daylight from a window to one side, neutral cream-
colored wall behind her with shallow depth of field, part of a houseplant or
framed art glimpsed at the edge of the frame...
```

The wrong version is the kind of prompt I (Claude) tend to write by default: verbose, scene-prescriptive, and liable to trigger compose mode by accident. Trust the reference. Describe only what's NEW.
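
A simple way to catch that habit is to note what the source photo already shows and check the prompt against it. A minimal sketch, assuming the scene tokens are listed by hand after looking at the avatar; `repainted_tokens` and the sample token list are hypothetical:

```python
def repainted_tokens(prompt: str, scene_tokens: list, same_setting: bool) -> list:
    """Hypothetical check: scene tokens the prompt re-lists although the source shows them."""
    # A new setting has to be described, so the setting lock does not apply.
    if not same_setting:
        return []
    # Collapse line breaks so multi-word tokens still match across wrapped lines.
    text = " ".join(prompt.lower().split())
    # Substring match on purpose: "plant" should also catch "houseplant".
    return [token for token in scene_tokens if token.lower() in text]


# Assumed tokens for an avatar shot in a cream-walled room.
SCENE = ["cream", "plant", "framed art", "daylight"]

right = "Edit @Image1 to add a beige low-top sneaker. Keep the room and lighting unchanged."
wrong = "Scene: soft natural daylight, cream-colored wall, part of a houseplant."

print(repainted_tokens(right, SCENE, same_setting=True))  # []
print(repainted_tokens(wrong, SCENE, same_setting=True))  # ['cream', 'plant', 'daylight']
```

Generic nouns such as "the room" and "lighting" pass, since they point back at the reference instead of describing it.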

## Multi-product UGC: still edit-style

Even with multiple references (avatar + product side view + product top view), the verb stays edit-style:

```
Edit @Image1: add a beige low-top sneaker matching @Image2 / @Image3 exactly
in her right hand, held at chest level with the side profile facing the lens.
Keep her face, hair, outfit, jewelry, the room, and the lighting unchanged
from @Image1. Replicate the sneaker's stitching pattern, suede toe, and
gum sole pixel-faithfully from @Image2 and @Image3 — do not invent details.
```

The product references work the same way in either style: `@Image2` and `@Image3` are still pixel anchors for the product. The only change is the verb at the top of the prompt.
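
The prompt above follows a fixed shape (add, keep, replicate), so it can be templated for multiple product shots. A sketch assuming the avatar is always `@Image1` and product references are numbered consecutively from `@Image2`; `product_edit_prompt` and `join_list` are hypothetical helpers:

```python
def join_list(items: list) -> str:
    """Hypothetical helper: join as "a", "a and b", or "a, b, and c"."""
    if len(items) <= 2:
        return " and ".join(items)
    return ", ".join(items[:-1]) + ", and " + items[-1]


def product_edit_prompt(product: str, placement: str, details: list, num_refs: int) -> str:
    """Hypothetical helper: edit-style prompt for an avatar plus product references."""
    # Assumption: @Image1 is the avatar, product shots start at @Image2.
    refs = [f"@Image{i}" for i in range(2, num_refs + 2)]
    slash_refs = " / ".join(refs)
    return (
        f"Edit @Image1: add {product} matching {slash_refs} exactly, {placement}. "
        "Keep her face, hair, outfit, jewelry, the room, and the lighting "
        "unchanged from @Image1. "
        f"Replicate the {join_list(details)} pixel-faithfully from {join_list(refs)}; "
        "do not invent details."
    )


prompt = product_edit_prompt(
    product="a beige low-top sneaker",
    placement="held in her right hand at chest level",
    details=["stitching pattern", "suede toe", "gum sole"],
    num_refs=2,
)
print(prompt)
```

Adding another product angle only changes `num_refs`; the opening verb and the keep clause stay fixed.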

## When this rule conflicts with another

- **Significant state change** (the segment needs an empty mouth, but the source shows a crystal in it) → still use edit-style if possible: "Edit @Image1: change her mouth to closed and relaxed (no crystal)." Escalate to compose-style only if banana fails to honor the edit.
- **Complete pose change** (sitting → standing) → edit-style usually still works ("Edit @Image1 to change her pose from sitting to standing in the same room"). Fall back to compose-style only if the pose change is so dramatic that pixel preservation isn't possible anyway.
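
Both cases share an order of operations: try the edit first, escalate only when it doesn't take. A rough sketch of that fallback; `render` stands in for whatever call submits a prompt to banana, `honored` stands in for your review of the result, and the limit of two edit attempts is an assumption rather than a rule from this guide:

```python
from typing import Callable, Tuple


def edit_then_escalate(
    change: str,
    compose_prompt: str,
    render: Callable[[str], str],    # hypothetical: prompt -> rendered image handle
    honored: Callable[[str], bool],  # hypothetical: did the requested change land?
    max_edit_tries: int = 2,         # assumed retry budget
) -> Tuple[str, str]:
    """Return (style used, image), preferring edit-style."""
    prompt = f"Edit @Image1: {change}."
    for _ in range(max_edit_tries):
        image = render(prompt)
        if honored(image):
            return "edit", image
    # Every edit attempt failed review, so fall back to a fresh frame.
    return "compose", render(compose_prompt)


# Stub renderer that echoes the prompt, just to exercise the control flow.
style, image = edit_then_escalate(
    change="change her mouth to closed and relaxed (no crystal)",
    compose_prompt="Compose a vertical 9:16 frame of the woman in @Image1.",
    render=lambda p: p,
    honored=lambda img: True,
)
print(style)  # edit
```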

## Why this matters for the downstream Seedance segment

The banana edit becomes Seg 1's `@Image1` for Seedance R2V. Seedance derives its first frame from this image, so if the banana edit looks like a polished AI render rather than a real creator selfie, the entire 12s video inherits that polished feel and the UGC authenticity is lost.

This is why the rule lives at the banana stage, not the Seedance stage: by the time Seedance runs, the aesthetic is already locked.
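
In pipeline terms, the handoff between the two stages is the last place to stop a polished frame. A minimal sketch of such a gate; `seg1_references`, the returned mapping, and the file name are hypothetical and do not reflect Seedance's real request format:

```python
def seg1_references(banana_edit: str, looks_like_source: bool) -> dict:
    """Hypothetical gate: promote a reviewed banana edit to Seg 1's @Image1."""
    # The first frame derives from this image, so a polished look must be fixed upstream.
    if not looks_like_source:
        raise ValueError("redo the banana edit in edit-style before running Seedance")
    return {"@Image1": banana_edit}


# "seg1_edit.png" is a placeholder file name.
print(seg1_references("seg1_edit.png", looks_like_source=True))
# {'@Image1': 'seg1_edit.png'}
```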

## How to apply

1. **Default**: every banana edit prompt destined for UGC starts with `Edit @Image1: ...`, not `Compose ...`.
2. **Setting check**: if the segment's setting matches the avatar's setting, don't list scene tokens in the prompt. Trust the reference.
3. **Quality check**: re-read your prompt before submitting. If it contains "photo-realistic" / "high-resolution" / "professional" / "studio quality", strip those — they trigger regen.
4. **Verify on output**: when you Read the rendered banana edit, ask "does this look like the user's selfie with a tweak, or like a fresh AI render of someone who resembles the user?" The first is right. The second means the prompt was compose-style.
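
Steps 1 to 3 inspect only the prompt text, so they can run as a single pre-submit pass; step 4 still needs eyes on the rendered image. A minimal sketch, assuming plain substring checks are enough; `preflight` and its message strings are hypothetical:

```python
# The four terms named in the quality check.
REGEN_WORDS = ("photo-realistic", "high-resolution", "professional", "studio quality")


def preflight(prompt: str, same_setting: bool, scene_tokens: list) -> list:
    """Hypothetical pre-submit pass: return problems, empty when the prompt is clean."""
    text = " ".join(prompt.lower().split())
    problems = []
    # Step 1: the prompt opens with the edit verb and the source reference.
    if not text.startswith("edit @image1"):
        problems.append("start with 'Edit @Image1'")
    # Step 2: no scene tokens when the setting matches the avatar's.
    if same_setting:
        problems += [f"drop scene token: {t}" for t in scene_tokens if t.lower() in text]
    # Step 3: no quality-upgrade words.
    problems += [f"strip quality word: {w}" for w in REGEN_WORDS if w in text]
    return problems


for problem in preflight(
    "Compose a photo-realistic frame with cream walls.",
    same_setting=True,
    scene_tokens=["cream walls"],  # assumed to be visible in the avatar already
):
    print(problem)
# start with 'Edit @Image1'
# drop scene token: cream walls
# strip quality word: photo-realistic
```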
