---
name: Two confirmation gates — plan summary BEFORE generation, banana edit BEFORE Seedance
description: Two pause points are mandatory in any paid generation pipeline. (1) Emit a plan summary BEFORE any generation and wait for user "go". (2) When the pipeline includes a banana edit step that feeds into Seedance R2V, generate the edit, show it to the user, wait for visual approval, THEN run Seedance. Banana edits are ~12-48cr; Seedance is ~400-600cr — wrong reference auto-chained to Seedance burns 50× the cost.
---

Two pause points are mandatory in any paid generation pipeline. Skipping either burns user credit and trust.

## Gate 1: Plan summary before any generation

After resolving inputs (uploads, prompt, model selection), emit a plan summary in this format:

```
PLAN SUMMARY
============
Type:        Multi-segment UGC video (3 segments + voice continuity)
Model:       Seedance 2.0 R2V + nano-banana-2 (per-segment edits)
References:  ~/path/to/source.png (1 source image)
Style:       Single-ref talking-head (Style A)
Script:      47 words → 24s total → 2 segments

Seg 1: 24 words / 12s — wide opener
Seg 2: 23 words / 12s — close reveal (reuse source ref, no edit)

Voice continuity: --reference-audio from Seg 1 mp3 → Seg 2

Estimated cost:
  Seg 1 R2V (12s, 1080p):  480 cr
  Seg 2 R2V (12s, 1080p):  480 cr
  Total Seedance:          960 cr

OK to proceed, or want to adjust duration / resolution / audio / aspect?
```

Wait for "yes / proceed / go" or a tweak. Don't infer consent from silence.
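
The counts in the summary (segments, words, seconds, credits) drift apart easily when typed by hand. A minimal sketch that derives them all from one segment list, using the 480 cr / 12s segment cost from the plan above; `Segment` and `plan_totals` are hypothetical names.

```python
from dataclasses import dataclass


@dataclass
class Segment:  # hypothetical helper type
    words: int
    seconds: int
    credits: int


def plan_totals(segments: list[Segment]) -> dict:
    """Derive every number in the plan summary from one segment list."""
    costs = [s.credits for s in segments]
    return {
        "segments": len(segments),
        "words": sum(s.words for s in segments),
        "seconds": sum(s.seconds for s in segments),
        "costs": costs,
        "total_cr": sum(costs),
    }


totals = plan_totals([Segment(24, 12, 480), Segment(23, 12, 480)])
print(totals["words"], totals["seconds"], totals["total_cr"])  # 47 24 960
```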

**Skip the explicit wait ONLY when** the user wrote `--yes`, `proceed`, `auto`, `--no-confirm`, or similar in the original request, OR Claude Code is running in auto mode (see below). Only the wait is skipped; the plan summary is still emitted.
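
A rough sketch of that skip rule, assuming the request is available as plain text and that only the four listed tokens count; `must_wait` is a hypothetical helper, not part of the CLI.

```python
import re

# Assumption: only the tokens listed above; "or similar" still needs judgment.
SKIP_TOKENS = {"--yes", "proceed", "auto", "--no-confirm"}


def must_wait(request: str, auto_mode: bool) -> bool:
    """Hypothetical helper: True if Gate 1 must block for an explicit "go"."""
    if auto_mode:
        return False
    # Whole-token match, so "autofocus" does not count as "auto".
    tokens = set(re.findall(r"[\w-]+", request.lower()))
    return SKIP_TOKENS.isdisjoint(tokens)


print(must_wait("Make a 24s UGC video --yes", auto_mode=False))  # False
print(must_wait("Add an autofocus shot", auto_mode=False))       # True
```

Token matching cannot read intent ("don't proceed yet" also contains `proceed`), so treat a match as a hint and keep waiting whenever the request is ambiguous.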

### Auto mode — gate STILL fires, just doesn't block

Claude Code's auto mode says "minimize interruptions, prefer action over planning". Auto mode optimizes for **low-cost reversible work** (file edits, research, planning); it does NOT bypass paid-generation gates. The skill takes precedence on cost-bearing actions.

In auto mode, Gate 1 compresses to:
1. **Emit the full plan summary as text** (same format as above) — BEFORE the bash call, not after
2. **Then immediately invoke the bash generation** in the same turn
3. The user reads the plan while the job runs (~1-3min for a Seedance segment) and can interrupt by killing the background task if the plan was wrong

What auto mode does NOT permit:
- ❌ Surfacing the plan AFTER the bash call has already started (user can't intervene before the spend)
- ❌ Skipping the plan entirely because "the brief was clear enough"
- ❌ Compressing or dropping the script (rule #8: UGC without a script is a guaranteed regression). If the user didn't supply quoted speech, draft it and put it in the plan summary so the user can read and correct it during the generation window.

In normal (non-auto) mode, Gate 1 stays as written — emit plan, wait for "go", then proceed.
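
Both modes share one ordering rule: the plan is emitted first, and only the wait differs. A minimal sketch under that reading, where `emit`, `ask`, and `launch` are hypothetical stand-ins for printing text, reading the user's reply, and starting the bash generation.

```python
from typing import Callable

APPROVALS = {"yes", "proceed", "go"}


def gate1(plan: str, auto_mode: bool, emit: Callable[[str], None],
          ask: Callable[[], str], launch: Callable[[], None]) -> bool:
    """Hypothetical Gate 1 driver. Returns True if generation was started."""
    emit(plan)  # always first, in every mode
    if not auto_mode and ask().strip().lower() not in APPROVALS:
        return False  # silence or a tweak request is not consent
    launch()
    return True


events: list[str] = []
gate1("PLAN SUMMARY ...", auto_mode=True,
      emit=lambda plan: events.append("plan"),
      ask=lambda: "",
      launch=lambda: events.append("launch"))
print(events)  # ['plan', 'launch']
```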

**Why this matters:** Generation costs tokens and time. Once started, the user can't easily change duration / resolution / audio-on-off mid-flight. Even when the briefer hands over full parameters, the confirmation pass catches generic settings (duration, resolution, audio on/off, aspect ratio) the user is most likely to want to override. Auto mode trades the explicit "go" wait for keeping the plan visible-but-fast — it does NOT trade the plan itself.

## Gate 2: Banana edit reference image before Seedance R2V

When the pipeline includes a banana edit step that feeds into Seedance:

1. Generate the banana edit
2. **STOP**. Display the result to the user with a short caption ("Reference for Seg N — does this match what you want?")
3. Wait for an explicit approval from the user
4. Only then proceed to Seedance R2V

This is NOT optional. Skip ONLY when:
- The user has *just* (in the same turn) seen the generated reference and said "go" / "yapalım" (Turkish for "let's do it")
- The user has explicitly told the agent in this session "auto-proceed without showing me references"
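
The steps and the two skip conditions can be sketched as one function. All names here (`gate2`, `show`, `ask`, `run_r2v`, the file names) are hypothetical; the sketch assumes a same-turn approval is recorded against the specific reference the user saw.

```python
from typing import Callable, Optional

APPROVALS = {"yes", "go", "proceed", "yapalım"}


def gate2(ref: str, seg: int,
          show: Callable[[str, str], None], ask: Callable[[], str],
          run_r2v: Callable[[str], str],
          approved_this_turn: Optional[str] = None,
          session_opt_out: bool = False) -> Optional[str]:
    """Hypothetical Gate 2 driver. Returns the video, or None if not approved."""
    # Skip only if this exact reference was just approved, or the user opted out.
    if not (session_opt_out or approved_this_turn == ref):
        show(ref, f"Reference for Seg {seg}: does this match what you want?")
        if ask().strip().lower() not in APPROVALS:
            return None  # no Seedance spend
    return run_r2v(ref)


# Approval of an older edit does not carry over to a regenerated one.
result = gate2("edit-v2.png", 1, show=lambda ref, caption: None,
               ask=lambda: "no", run_r2v=lambda ref: f"video({ref})",
               approved_this_turn="edit-v1.png")
print(result)  # None
```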

## Why the banana gate matters

Banana edit: ~12-48cr (cheap, fast — 30-60s). Seedance R2V: ~400-600cr (expensive, slow — 3-5min).

**The cost asymmetry means a wrong banana that's caught early costs ~12-48cr; a wrong banana that goes through Seedance costs 50× more.** The 30-second pause for visual approval is cheap insurance.
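
A quick check of the multiplier, assuming the credit ranges quoted in this section; $C_{\text{edit}}$ and $C_{\text{R2V}}$ are symbols introduced here for the cost of one banana edit and one Seedance run.

$$
\frac{400}{48} \approx 8.3 \;\le\; \frac{C_{\text{R2V}}}{C_{\text{edit}}} \;\le\; \frac{600}{12} = 50
$$

So 50× is the top of the range; a 480cr segment against a 12cr edit sits at 40×.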

Real example from production: a mom-selfie hook segment was banana-edited with third-person framing (mom holding the phone, viewer outside watching her). The user wanted the actual selfie POV (camera = phone, mom looking directly at the viewer). Auto-chaining the edit into Seedance burned ~360cr on the wrong framing because no approval gate stopped the chain.

## How to apply

- **Hallucination self-check BEFORE asking the user.** Banana / image-edit models routinely produce anatomical glitches: severed wrists, floating hands, six-fingered grips, double earrings on one ear, mismatched eyes, distorted mouths, props phasing through hands. The agent must open the rendered image with the Read tool and check it for these anomalies before surfacing it for approval. If anything is clearly broken, **regenerate immediately without asking** (~12cr), and only show the user once the agent is reasonably confident the image is clean. Don't waste the user's attention on obviously broken outputs.

  **Quick checklist (~5s scan):**
  - Hands: 5 fingers each, all visible if not occluded, wrists clearly connected to forearms, fingers curled naturally around any held object, no doubled or floating hands
  - Eyes: matching pair, both pupils intact, no extra eyes, eyebrows symmetric
  - Ears: 2 only, symmetric, jewelry matches if any
  - Mouth: natural shape, lips not distorted, teeth not broken
  - Held / contact objects: natural grip, contact points logical (palm under sole, finger over edge — not phasing through)
  - General: no extra arms, doubled features, floating limbs, surreal artifacts (unless explicitly requested)

  Banana retries are cheap (~12cr) — the user's attention is not. Use 1-2 silent regens to fix obvious anatomy before paging the user. If the third generation still has issues, surface BOTH problem versions so the user can decide which path to tweak rather than guessing.

  **Tweak strategies that fix common issues without major prompt rewrites:**
  - Severed wrist on a held object → switch to a TWO-HAND pose ("both hands cradling the X"). Banana handles two-hand grips far more reliably than partially-occluded single hands.
  - Floating prop → add explicit contact verbs ("palm wrapped around the heel, fingers gripping the toe").
  - Six fingers / extra hand → add a guard clause: "exactly five fingers per hand, no extra digits, anatomically correct hands and wrists."

- After every banana edit destined for Seedance: pause and surface the image. Write one short caption with what you see in it ("mom standing center, phone in selfie pose, mural behind") so the user can verify it matches their intent without having to re-derive your interpretation.

- **Always include the file path AND/OR the public URL of the rendered image in the approval message.** The user opens it natively (Finder / Preview / browser) and does not see the inline render the agent saw via the Read tool. Prefer R2 / `library.quickdesign.io` / `ext.quickdesign.io` URLs over provider temp URLs (`tempfile.aiquickdraw.com`, `fal.media`): the QuickDesign URLs are stable, never expire, and route via the QuickDesign CDN. The CLI's `storage_urls[0]` carries the R2 URL once the storage upload has completed; fall back to the provider URL only while it hasn't. Give both forms when available (this example shows the provider-URL fallback):
  ```
  Path : /Users/enes/Downloads/funtle-seg1-edit.png
  URL  : https://tempfile.aiquickdraw.com/vnp/220afa84...jpeg
  ```
  Drop the URL line if not yet uploaded; drop the path line if the image only exists remotely. **Never** ask for approval with only a verbal description — the user must be able to physically view the file before saying yes/no/regenerate. This is a hard requirement; the banana-edit gate exists *because* visual mismatches cost 50× downstream.
- If the user said "yapalım" / "go" / "proceed" referring to the **plan**, that does NOT cover the reference image — those words approve the next concrete *action* (generate the edit), not the rendered output.
- For multi-segment pipelines: pause at each segment's banana edit. Don't fire all banana edits in parallel and then show 3 references at once — generate one, show, approve, render Seedance for that segment, then move to next segment's banana.
- If the banana edit looks good and the user is paying attention (active session), one short turn for approval is fine. If the session is autonomous / wakeup-driven, leave the Seedance launch for next turn after explicit user signal.
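
The silent-regen budget and the approval message can be sketched together. `generate` and `find_defects` are hypothetical stand-ins for the banana call and the agent's visual checklist, and the paths and `example.com` URLs are placeholders; only `storage_urls[0]` comes from the CLI description above.

```python
from typing import Callable, Optional

MAX_SILENT_REGENS = 2  # first render + 2 retries = 3 generations


def self_check(generate: Callable[[], str],
               find_defects: Callable[[str], list]) -> tuple:
    """Return (clean_image, []) or (None, flawed_versions) for the user to pick from."""
    flawed = []
    for _ in range(1 + MAX_SILENT_REGENS):
        image = generate()
        if not find_defects(image):
            return image, []
        flawed.append(image)
    return None, flawed


def approval_message(caption: str, path: Optional[str] = None,
                     storage_urls: Optional[list] = None,
                     provider_url: Optional[str] = None) -> str:
    """Caption plus at least one way to open the file."""
    # Prefer the R2 URL; use the provider URL only if the upload is not done.
    url = storage_urls[0] if storage_urls else provider_url
    if not path and not url:
        raise ValueError("cannot ask for approval without a path or URL")
    lines = [caption]
    if path:
        lines.append(f"Path : {path}")
    if url:
        lines.append(f"URL  : {url}")
    return "\n".join(lines)


# Hypothetical run: the first render has a defect, the second is clean.
renders = iter(["v1.png", "v2.png", "v3.png"])
defects = {"v1.png": ["six fingers"]}
clean, flawed = self_check(lambda: next(renders), lambda img: defects.get(img, []))
message = approval_message("mom center, phone in selfie pose", path=clean,
                           storage_urls=[],
                           provider_url="https://example.com/tmp.jpeg")
print(message)
```

In a multi-segment pipeline, run this once per segment, in order, and finish that segment's approval and Seedance render before starting the next edit.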

## Exception — talking-head UGC with no banana edit

When the segment uses the original source reference (no edit), Gate 2 doesn't apply because there's nothing rendered to approve — the source is what the user already gave us. Only Gate 1 (plan summary) applies.

**But:** "no banana edit" is a real choice that should be surfaced in the plan summary, not assumed. For UGC where the avatar holds / wears / interacts with a product:
- **Banana edit pre-stage** = the avatar+product composition is rendered as one image first, then fed as a single `@Image1` to Seedance R2V. It costs ~12-48cr extra, but the agent and the user both see the composition before paying for the 12s video, and the render drifts less.
- **Direct R2V multi-ref** = avatar and product are passed as two separate `--reference-image` flags, and R2V composes the interaction during generation. Cheaper, but the composition is unseen until the video lands; if R2V doesn't render the avatar holding the product naturally, the segment is wasted.

Neither is universally "right". For first-time UGC with a new avatar and a new product, banana pre-stage is the safer default; for repeat work where the avatar's identity is known to render cleanly, direct multi-ref R2V is fine. **State which path you're taking in the plan summary** so the user can flip it before generation.
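
One way to encode that default so it always lands in the plan summary. `default_path` and the path labels are hypothetical, and the sketch assumes any avatar not yet known to render cleanly gets the safer pre-stage path.

```python
def default_path(interacts_with_product: bool, avatar_known_clean: bool) -> dict:
    """Hypothetical helper: suggest a reference path the user can still flip."""
    if not interacts_with_product:
        path = "source reference, no edit"
    elif avatar_known_clean:
        path = "direct R2V multi-ref"
    else:
        # Assumption: an unproven avatar always defaults to the safer path.
        path = "banana edit pre-stage"
    return {
        "plan_line": f"Reference path: {path}",
        "gate2": path == "banana edit pre-stage",  # only an edit needs approval
    }


first_time = default_path(interacts_with_product=True, avatar_known_clean=False)
print(first_time["plan_line"])  # Reference path: banana edit pre-stage
```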

## Cost-asymmetry summary

| Action | Cost | If wrong |
|---|---|---|
| Plan summary (Gate 1 emit) | 0 | Catch wrong duration/resolution before any generation — saves 100% |
| Banana edit | 12-48cr | Catch wrong framing/composition — saves 50× downstream |
| Seedance R2V | 400-600cr | Already burnt, must re-run = 2x the cost of original |

Both gates are cheap insurance against expensive mistakes.
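
A worked example for one segment whose first edit is wrong, assuming a 12cr edit ($e$), a 480cr Seedance run ($v$), and a second edit that is correct; the symbols are introduced here for illustration.

$$
\begin{aligned}
C_{\text{caught at Gate 2}} &= 2e + v = 2(12) + 480 = 504\ \text{cr} \\
C_{\text{auto-chained}} &= 2e + 2v = 2(12) + 2(480) = 984\ \text{cr}
\end{aligned}
$$

The difference is one full Seedance run ($v = 480$ cr), which is what the pause saves.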

## Use `AskUserQuestion` for structured choice gates

When the gate is a *choice between alternatives* (model, style, aspect ratio, "regenerate vs proceed"), do not pose it as a free-form prose question — call the `AskUserQuestion` tool. The user gets a clickable picker with each option's tradeoff visible at a glance, and the answer comes back in a structured envelope you can route from. Free-form text replies are reserved for open-ended approval ("does this banana edit look right?" → user types yes / no / change X).

**Required convention from the tool itself:** if you have a recommendation, put it **first** and append `(Recommended)` to the option label. The tool docs are explicit about this; skipping the suffix removes the cue that steers users away from low-quality choices.

Each question has:
- 1 short header (≤12 chars, e.g. `Model`, `Style`, `Approve`)
- 1 clear question sentence
- 2-4 options, each with a `description` that names the tradeoff (cost / quality / time / capability)
- `multiSelect: false` for picker gates; `true` only when "select all that apply" actually makes sense (e.g. enabling features)

The UI auto-adds an "Other" option for free-text input — never include it yourself.
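
These conventions are easy to lint before calling the tool. A minimal sketch, assuming the question is held as a dict keyed by `question`, `header`, `options`, `label`, and `description` as in this doc; `check_question` is a hypothetical helper and does not reflect the tool's own validation.

```python
def check_question(q: dict) -> list[str]:
    """Hypothetical lint: return a list of convention violations (empty = OK)."""
    problems = []
    if not 1 <= len(q["header"]) <= 12:
        problems.append("header must be 1-12 chars")
    options = q["options"]
    if not 2 <= len(options) <= 4:
        problems.append("need 2-4 options")
    for i, opt in enumerate(options):
        label = opt["label"].strip()
        if not opt.get("description"):
            problems.append(f"option {i + 1} has no tradeoff description")
        if label.lower() == "other":
            problems.append("the UI adds 'Other' itself")
        if label.endswith("(Recommended)") and i != 0:
            problems.append("recommended option must come first")
    return problems


draft = {
    "question": "Render at which resolution?",
    "header": "Resolution",
    "options": [
        {"label": "720p", "description": "Cheaper, ~360cr."},
        {"label": "1080p (Recommended)", "description": "~480cr/12s segment."},
    ],
}
print(check_question(draft))  # ['recommended option must come first']
```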

### Gate-by-gate canonical patterns

**Model picker** (when more than one model in the registry is viable for the request — see `../pipelines/ugc-video.md#model-picker`):

```
question: "Which video model should I use for the 3 talking-head segments?"
header:   "Model"
options:
  1. label: "Seedance 2.0 R2V (Recommended)"
     description: "Reference labels + audio_urls voice lock + 4-15s grid. ~480cr/12s. Default for multi-segment UGC."
  2. label: "Sora 2 i2v"
     description: "Cleaner native audio, but no audio_urls so voice will drift between segments. 4/8/12s only. ~700cr/12s."
  3. label: "Kling 2.1 Standard"
     description: "Cheapest path. 5 or 10s only — your script needs splitting. No reference grammar."
```
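
Duration is one quick test for whether more than one model is viable. A sketch using the grids from the option descriptions above, assuming Seedance's 4-15s grid steps in whole seconds; `fits_without_resplit` is a hypothetical helper.

```python
# Duration grids taken from the option descriptions above.
DURATIONS = {
    "Seedance 2.0 R2V": set(range(4, 16)),  # assumption: whole seconds, 4..15
    "Sora 2 i2v": {4, 8, 12},
    "Kling 2.1 Standard": {5, 10},
}


def fits_without_resplit(segment_seconds: list[int]) -> list[str]:
    """Hypothetical helper: models that accept every segment length as planned."""
    return [model for model, grid in DURATIONS.items()
            if all(s in grid for s in segment_seconds)]


print(fits_without_resplit([12, 12, 12]))  # ['Seedance 2.0 R2V', 'Sora 2 i2v']
```

A model that fails this test can still appear in the picker, as Kling does, as long as its description says the script needs splitting.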

**Transition style** (when the user hasn't named one):

```
question: "How should the segments cut together?"
header:   "Style"
options:
  1. label: "Single reference (Recommended)"
     description: "Same source image for every segment. Cheapest, default for plain UGC. Seedance produces natural variation."
  2. label: "Angle-cut"
     description: "Banana edit per segment for new angles (cinematic / podcast / 'second angle'). +12-48cr per edit."
  3. label: "Framing progression"
     description: "Wide → medium → close. Banana edit only for the macro middle segment. Use for product reveals."
```
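
To quote the tradeoff in credits, the extra edit cost per style can be estimated as below. The style keys and `extra_edit_cost` are hypothetical, and the sketch assumes angle-cut edits every segment (including the first) and ignores retries.

```python
EDIT_CR_MIN, EDIT_CR_MAX = 12, 48  # per banana edit


def extra_edit_cost(style: str, segments: int) -> tuple[int, int]:
    """Hypothetical helper: (min, max) credits added on top of the Seedance runs."""
    edits = {
        "single-reference": 0,       # same source image everywhere
        "angle-cut": segments,       # assumption: one edit for every segment
        "framing-progression": 1,    # only the macro middle segment
    }[style]
    return edits * EDIT_CR_MIN, edits * EDIT_CR_MAX


print(extra_edit_cost("angle-cut", 3))  # (36, 144)
```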

**Banana edit approval** (Gate 2, after generating the edit and showing the image, when the decision reduces to proceed / regenerate / fall back to the source):

```
question: "Use this banana edit as the Seg 2 reference?"
header:   "Approve"
options:
  1. label: "Looks good — proceed (Recommended)"
     description: "Run Seedance R2V with this edit. ~480cr."
  2. label: "Regenerate with tweaks"
     description: "Tell me what to change in the prompt and I'll re-edit. ~12cr per retry."
  3. label: "Cancel this segment"
     description: "Skip the edit and reuse the original source reference instead. 0 extra cost."
```
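
A sketch of routing that answer. It assumes the reply has already been reduced to the option's position (or `None` for free-text "Other" input), which is not the tool's actual response shape; the action names are hypothetical.

```python
from typing import Optional

# Hypothetical action names, keyed by option position in the picker above.
ACTIONS = {
    1: "run_r2v_with_edit",
    2: "collect_tweaks_and_regenerate",
    3: "use_source_reference",
}


def route_gate2(choice: Optional[int]) -> str:
    """Free text or an unknown choice is feedback to read, never approval."""
    return ACTIONS.get(choice, "read_feedback_and_ask_again")


print(route_gate2(None))  # read_feedback_and_ask_again
```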

**Resolution / cost confirm** (when the briefer didn't specify and the multiplier is ≥2x):

```
question: "Render at which resolution?"
header:   "Resolution"
options:
  1. label: "1080p (Recommended)"
     description: "Standard for UGC reels. ~480cr/12s segment."
  2. label: "720p"
     description: "Cheaper, ~360cr. Quality loss visible on large screens but fine for social-only."
  3. label: "Auto"
     description: "Let Seedance pick based on the reference image's aspect. Usually 1080p."
```

### When NOT to use `AskUserQuestion`

- Open-ended approval where the user is likely to type custom feedback ("does this banana look right?"). The `Other` field accepts free text, but the feedback is usually more nuanced than 4 buttons can frame, so use a normal prose pause. Keep the Gate 2 picker for cases where the only decision left is proceed / regenerate / fall back.
- Yes/no with no meaningful tradeoff — just ask.
- Mid-flight progress updates ("Seg 2 done, moving to Seg 3") — these are status, not decisions.
- Plan summary itself — Gate 1 is intentionally a long structured prose dump because the user needs to see *all* parameters at once, not just a 4-option subset.

### Mental model

`AskUserQuestion` is for *forks in the road*. Plain prose pauses are for *open-ended review*. Both are confirmation gates; they're just different shapes.
