---
name: Connecting QuickDesign to claude.ai via MCP — when the user is on the web, not in a terminal
description: QuickDesign exposes a Remote HTTP MCP server at app.quickdesign.io/api/mcp. claude.ai users add it once via Settings → Connectors → "Add custom connector"; the OAuth 2.1 flow walks them through QuickDesign login + consent. Once connected, every chat can call quickdesign_* tools without the CLI installed. This doc tells the agent how to guide a user through that connect flow AND how to recognize when the MCP path (vs. the CLI path) is the right answer for what the user is asking.
---

# Connecting QuickDesign to claude.ai via MCP

QuickDesign ships two paths into the same backend:

- **CLI path** — `quickdesign` binary on the user's machine. Works in Claude Code, Claude Desktop, terminals, scripts.
- **MCP path** — Remote HTTP MCP server at `https://app.quickdesign.io/api/mcp`. Works in claude.ai (web), Claude Desktop's connector UI, and any other MCP-aware client. No local binary required.

Both paths surface (mostly) the same tools and hit the same BFF, with the same identity and the same credit pool. The user doesn't have to pick one; they can connect both.

## When the agent should suggest the MCP path

If the user mentions any of the following, the MCP path is likely the right pointer:

- "I'm using claude.ai" / "from the web" / "in the browser"
- "I don't want to install anything" / "I'm not on my dev machine"
- "Can I do this from ChatGPT?" — MCP works there too (most MCP-aware clients support OAuth)
- "I'm in Claude Desktop and don't want to mess with config files" — Desktop's GUI connector works with the same OAuth flow
- The user is asking about brand research / cost lookup / generation but isn't running a terminal (generation itself is still CLI-only; see "What tools are NOT available via MCP")

When the user is clearly in Claude Code with the CLI installed, the CLI path is faster and richer: it covers all 25 tools, while Phase 1 MCP ships only 10. Don't push MCP on Claude Code users.
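
A minimal sketch of this routing rule, showing the order in which the signals are checked. The `Session` fields, `choose_path`, and its return values are hypothetical names for illustration; they are not part of QuickDesign's CLI or MCP API.

```python
from dataclasses import dataclass


@dataclass
class Session:
    """Hypothetical summary of what the agent knows about the user's setup."""

    in_claude_code: bool = False
    cli_installed: bool = False
    on_web: bool = False          # claude.ai or another browser-based client
    avoids_install: bool = False  # "I don't want to install anything"
    no_terminal: bool = False     # not on a dev machine, or GUI only


def choose_path(session: Session) -> str:
    """Hypothetical helper: return "cli", "mcp", or "ask"."""
    # Claude Code with the CLI is checked first, so MCP is never pushed there.
    if session.in_claude_code and session.cli_installed:
        return "cli"
    # Any single web / no-install / no-terminal signal points at MCP.
    if session.on_web or session.avoids_install or session.no_terminal:
        return "mcp"
    # No clear signal: ask the user which surface they are on.
    return "ask"


print(choose_path(Session(on_web=True)))  # mcp
```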

## How a user connects claude.ai

This is the canonical flow. The agent should be able to walk a user through it from a fresh state:

1. Open https://claude.ai → click your profile (bottom left) → **Settings** → **Connectors**.
2. Click **Add custom connector**.
3. Paste the URL: `https://app.quickdesign.io/api/mcp`
4. Leave authentication set to **OAuth** (the default). The connector auto-discovers QuickDesign's OAuth endpoints via the `/.well-known/oauth-authorization-server` metadata we serve.
5. Click **Add**. claude.ai opens a popup to `my.quickdesign.io/mcp/authorize` showing the OAuth consent screen.
6. If not already logged in, the user logs in to QuickDesign with their usual email/password (or magic link).
7. The consent screen lists the requested scopes ("Search Spy Brands library, view ads, look up models / costs, list your designs") and offers **Allow** / **Deny**.
8. After **Allow**, claude.ai obtains a token in the background and the connector's status turns green.
9. The `quickdesign_*` tools are now available in any new chat.
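
claude.ai handles the discovery in step 4 and opens the popup in step 5 on its own, but a rough sketch of what an OAuth 2.1 client does there can help when diagnosing a failed connect. The sketch uses PKCE with `S256`. The function names, `client_id`, `redirect_uri`, and the inline `metadata` value are hypothetical, and the sketch makes no network calls.

```python
import base64
import hashlib
import secrets
from urllib.parse import urlencode


def pkce_challenge(verifier: str) -> str:
    """S256 challenge: unpadded base64url of SHA-256(verifier)."""
    digest = hashlib.sha256(verifier.encode("ascii")).digest()
    return base64.urlsafe_b64encode(digest).rstrip(b"=").decode("ascii")


def authorize_url(metadata: dict, client_id: str, redirect_uri: str,
                  verifier: str, state: str) -> str:
    """Build the URL the consent popup would open."""
    query = urlencode({
        "response_type": "code",
        "client_id": client_id,
        "redirect_uri": redirect_uri,
        "state": state,
        "code_challenge": pkce_challenge(verifier),
        "code_challenge_method": "S256",
    })
    return f"{metadata['authorization_endpoint']}?{query}"


# Hypothetical stand-in for the JSON a client would fetch from the
# /.well-known/oauth-authorization-server endpoint.
metadata = {"authorization_endpoint": "https://my.quickdesign.io/mcp/authorize"}
verifier = secrets.token_urlsafe(32)  # 43 characters, the PKCE minimum length
popup_url = authorize_url(
    metadata,
    client_id="example-client",                   # hypothetical
    redirect_uri="https://example.com/callback",  # hypothetical
    verifier=verifier,
    state=secrets.token_urlsafe(16),
)
print(popup_url)
```

The verifier stays with the client and is sent only when the authorization code is exchanged for a token in step 8, so an intercepted code is not enough to obtain one.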

If anything fails mid-flow, the user should:

- Retry once in an Incognito/private window. Browser extensions sometimes block third-party cookies, and they are usually disabled in private windows.
- Remove the connector entry in claude.ai and re-add it (a stale token from a half-finished setup can linger).

## What tools are available via MCP (Phase 1)

Phase 1 ships read-mostly tools so we get the OAuth + transport plumbing battle-tested before adding paid generation:

| MCP tool | What it does | Cost |
|---|---|---|
| `quickdesign_spy_search_brands` | Search the Spy Brands library by name. Diacritic-insensitive, prefix/suffix-tolerant. | 0 |
| `quickdesign_spy_get_brand` (Phase 2) | Single brand by id | 0 |
| `quickdesign_spy_get_brand_ads` (Phase 2) | List a brand's ads | 0 |
| `quickdesign_spy_best_ads` (Phase 2) | Top performing ads across the library | 0 |
| `quickdesign_spy_trending_ads` (Phase 2) | Trending feed | 0 |
| `quickdesign_spy_add_brand` (Phase 2) | Register a new brand on demand | 0 |
| `quickdesign_models` (Phase 2) | List active AI models with categories + cost shape | 0 |
| `quickdesign_calculate_cost` (Phase 2) | Compute exact credit cost for a model + params | 0 |
| `quickdesign_design_list` (Phase 2) | List the user's saved designs | 0 |
| `quickdesign_brand_scrape` (Phase 2) | Brand DNA scrape (colors / fonts / logo) | 0 |

**Phase 2 paid generation (`quickdesign_image_generate`, `_video_generate`, `_ad_creator_generate`, etc.) is deferred** until the OAuth path is stable. Until then, paid generation stays CLI-only, and the agent should NOT promise these tools to MCP-on-web users.
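
Because the rollout is phased, the server's reply to MCP's `tools/list` request is a safer guide than a static table. A minimal sketch of that check, assuming a single unpaginated reply; the helper names and the contents of `sample_response` are hypothetical, not a captured server response.

```python
import json


def tools_list_request(request_id: int) -> str:
    """Serialize the JSON-RPC 2.0 message an MCP client sends to list tools."""
    return json.dumps({"jsonrpc": "2.0", "id": request_id, "method": "tools/list"})


def quickdesign_tools(response: dict) -> set[str]:
    """Hypothetical helper: names of the quickdesign_* tools in one reply.

    Assumption: the reply is a single page (any nextCursor is ignored).
    """
    names = (tool["name"] for tool in response["result"]["tools"])
    return {name for name in names if name.startswith("quickdesign_")}


# Hypothetical reply, trimmed to one tool.
sample_response = {
    "jsonrpc": "2.0",
    "id": 1,
    "result": {
        "tools": [
            {"name": "quickdesign_spy_search_brands", "inputSchema": {"type": "object"}},
        ]
    },
}

available = quickdesign_tools(sample_response)
print("quickdesign_spy_search_brands" in available)  # True: safe to offer
print("quickdesign_image_generate" in available)     # False: point to the CLI
```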

## What tools are NOT available via MCP

Anything that hits user credits is currently CLI-only. If a claude.ai user asks for image / video generation, the agent should:

1. Confirm what they want.
2. Tell them generation is currently CLI-only (Phase 2 of the MCP rollout will bring it).
3. Offer the alternatives:
   - Install the CLI (`npm install -g @quickdesign/cli` + `quickdesign init`) and run it locally.
   - Open a Claude Code session if they have it.
   - Wait for Phase 2 if they prefer to keep using claude.ai.

## Troubleshooting

| Symptom | Likely cause | Fix |
|---|---|---|
| "Connector failed to authorize" | Browser blocked the popup or third-party cookies | Allow popups for claude.ai; try an Incognito window |
| Tools missing after connect | Stale connector cache | Remove + re-add the connector |
| `401 invalid_token` mid-chat | Refresh-token rotation hit a race | Retry the same prompt; claude.ai auto-refreshes on the next call |
| `403 forbidden` on a tool | Tool requires a paid plan or a specific scope that the user's account doesn't have | Check the account's plan and entitlements; the same restriction applies in the CLI |
| Connector never appears | Custom-connector feature is plan-gated on claude.ai (Pro/Max/Team) | Free-tier users should use the CLI path |

## Privacy / scope notes

Tokens issued via this OAuth flow carry the audience `aud: 'mcp'`, which keeps them distinct from the user's regular CLI / web JWTs. The user can revoke them at any time from QuickDesign account settings or by removing the connector in claude.ai. The server stores tokens hashed at rest; the plaintext lives only in claude.ai's secure storage.

## How this doc fits with the rest of the skill

- The CLI / Claude Code surface is the canonical path for power users — every existing skill rule applies as written.
- This MCP path is a strict subset of capabilities for users who can't or won't install the CLI.
- When the agent is unsure which path the user is on, ask: *"Are you running this in Claude Code (with the CLI installed) or in claude.ai (web)?"* The answer determines which surface the agent calls into.
