# Deploy Meta — publish ads + analyze your own Meta performance

`quickdesign meta …` wraps the BFF's `/api/deploy-meta/*` routes. It has two halves:
**publish** (designs → Meta ads) and **analytics** (your own ad performance).

## Prerequisite — Meta must be connected in the app

Every subcommand needs the user's Meta (Facebook) account connected to
QuickDesign. If you see `No valid Meta access token found`, tell the user to
open **app.quickdesign.io/deploy-meta** and complete the "Connect Meta" step,
then retry. The CLI cannot do this step; it is an OAuth flow that runs in the app.
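
A script can watch for that error and print the next step instead of failing
silently. This is a minimal sketch: `meta_run` is a hypothetical helper (not
part of the CLI), and it captures stderr, where the CLI writes its
diagnostics.

```bash
# Hypothetical helper: run a `quickdesign meta` subcommand and flag a missing connection.
meta_run() {
  # Diagnostics go to stderr, so capture it along with stdout.
  if out=$(quickdesign meta "$@" 2>&1); then rc=0; else rc=$?; fi
  printf '%s\n' "$out"
  case "$out" in
    *"No valid Meta access token found"*)
      echo 'Open app.quickdesign.io/deploy-meta, complete "Connect Meta", then retry.' >&2
      return 1 ;;
  esac
  return "$rc"   # otherwise pass the CLI's own exit code through
}
```

Call it as `meta_run accounts --human`. Because it merges stderr into stdout, it
suits output meant for people better than output another tool will parse.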

## Safety model — everything is created PAUSED

`meta publish` creates the campaign, ad set and every ad with
**status=PAUSED** on Meta. Nothing delivers and no budget is spent until the
user activates the campaign in Meta Ads Manager. Always tell the user this
after publishing: it reassures them that nothing is spending yet, and it
reminds them that activation is a manual step they still have to take.
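
One way to avoid forgetting the reminder is to attach it to the publish call.
In this sketch, `publish_with_reminder` is a hypothetical wrapper, and it
assumes the CLI exits non-zero when the publish request fails.

```bash
# Hypothetical wrapper: publish, then print the PAUSED reminder.
publish_with_reminder() {
  # Assumption: a non-zero exit means the publish failed, so skip the reminder.
  quickdesign meta publish "$@" || return
  echo "Everything is created PAUSED. Activate the campaign in Meta Ads Manager to start delivery." >&2
}
```

It forwards its arguments unchanged, so it takes the same flags as `meta publish`.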

## The flow

```bash
# 1. Discover ids (account currency matters for --budget)
quickdesign meta accounts --human          # → ad_account_id (act_…)
quickdesign meta pages --human             # → page_id (required for publish)
quickdesign meta pixels --account act_X    # optional, recommended for OUTCOME_SALES

# 2. Pick designs from the user's library
quickdesign design list --limit 20

# 3. Publish (new campaign; everything PAUSED)
quickdesign meta publish \
  --account act_X --page 1234567890 \
  --name "Summer Sale UGC" --objective OUTCOME_SALES \
  --budget 50 --pixel 987654 \
  --design 1234 --design 5678 \
  --caption "Feel the difference" --cta SHOP_NOW --url https://shop.example.com \
  --wait --human

# 3b. Or into an existing campaign / ad set
quickdesign meta campaigns --account act_X --human
quickdesign meta adsets --campaign <campaignId> --human
quickdesign meta publish … --campaign-id <id> [--adset-id <id>] …

# 3c. Per-design customization (different captions per ad)
quickdesign meta publish … --designs-json ./ads.json
# ads.json: [{"design_id":1234,"caption":"…","headline":"…","cta_type":"SHOP_NOW","target_url":"…"}, …]

# 4. Track (also: --wait above does this inline)
quickdesign meta publish-status <jobId> --watch --human
```
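
For step 3c, a filled-in file makes the shape easier to copy. This sketch uses
only the keys listed in the `ads.json` comment. The captions, headlines and the
`write_ads_json` helper are made up for illustration.

```bash
# Hypothetical helper: write a two-ad file for --designs-json to the path in $1.
# The quoted 'EOF' stops the shell from expanding "$20" inside the caption.
write_ads_json() {
  cat > "$1" <<'EOF'
[
  {"design_id": 1234, "caption": "Feel the difference", "headline": "Summer Sale",
   "cta_type": "SHOP_NOW", "target_url": "https://shop.example.com"},
  {"design_id": 5678, "caption": "$20 off this week", "headline": "Summer Sale",
   "cta_type": "SHOP_NOW", "target_url": "https://shop.example.com"}
]
EOF
}
```

Run `write_ads_json ./ads.json`, then pass `--designs-json ./ads.json` to
`meta publish`.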

A job is terminal when `completed_tasks + failed_tasks === total_tasks`, so a
terminal job can still contain failed tasks. Each task moves through
`pending → uploading_media → creating_adset → creating_ad → completed | failed`
(failed tasks carry an `error_message`).
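
The terminal check can be sketched as a small function that also separates a
clean finish from one with failures. It assumes you have already read the three
counters from the job status. The `job_outcome` name and its output labels are
hypothetical, not CLI output.

```bash
# Hypothetical helper. Args: completed_tasks failed_tasks total_tasks
job_outcome() {
  completed=$1 failed=$2 total=$3
  if [ $((completed + failed)) -ne "$total" ]; then
    echo running        # not terminal yet, keep watching
  elif [ "$failed" -gt 0 ]; then
    echo has_failures   # terminal, but check error_message on the failed tasks
  else
    echo succeeded      # terminal, every task completed
  fi
}

job_outcome 1 0 2   # → running
job_outcome 1 1 2   # → has_failures
job_outcome 2 0 2   # → succeeded
```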

## Analytics

```bash
# Account-level timeseries + previous-period comparison (live Meta API, 10-30s)
quickdesign meta insights --account act_X --preset last_30d --human
quickdesign meta insights --account act_X --since 2026-05-01 --until 2026-05-31

# Per-creative report (cached — may lag reality)
quickdesign meta report --account act_X --preset last_30d --human

# Creative grades: which ads to kill / scale
quickdesign meta radar --account act_X --human
quickdesign meta radar --account act_X --compute --human   # re-sync first (~30-90s)
```

Radar categories and what to recommend:

| Category | Meaning | Recommendation |
|---|---|---|
| `winner` | High grade + meaningful spend | Scale budget |
| `high_potential` | High grade, low spend | Push more budget to test |
| `iteration_candidate` | Middling metrics | Iterate on the creative (new hook/visual) |
| `underperformer` | Low grade | Pause/kill, reallocate |
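
The table maps directly onto a lookup, which helps when summarizing many
creatives at once. In this minimal sketch, `radar_advice` is a hypothetical
helper, and the fallback for unknown categories is an assumption.

```bash
# Hypothetical helper: turn a radar category into the recommendation from the table.
radar_advice() {
  case "$1" in
    winner)              echo "Scale budget" ;;
    high_potential)      echo "Push more budget to test" ;;
    iteration_candidate) echo "Iterate on the creative (new hook/visual)" ;;
    underperformer)      echo "Pause/kill, reallocate" ;;
    # Assumption: fail on an unknown category rather than guess a budget action.
    *) echo "Unknown category: $1" >&2; return 1 ;;
  esac
}

radar_advice winner   # → Scale budget
```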

When the report or radar numbers look stale, run `meta radar --compute` once,
then re-read them. Don't run `--compute` in a loop: each run hits the Meta API
hard and takes ~30-90s.
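
The "compute once, then re-read" rule can be enforced with a simple guard. This
sketch assumes one re-sync per account per shell session is enough.
`radar_refresh` and `synced_accounts` are hypothetical names.

```bash
synced_accounts=""   # hypothetical: accounts already re-synced in this shell

# Hypothetical helper: re-sync an account at most once, then read radar and report.
radar_refresh() {
  case " $synced_accounts " in
    *" $1 "*) ;;   # already re-synced, skip the slow call
    *) quickdesign meta radar --account "$1" --compute --human >/dev/null || return
       synced_accounts="$synced_accounts $1" ;;
  esac
  quickdesign meta radar --account "$1" --human
  quickdesign meta report --account "$1" --preset last_30d --human
}
```

The guard lives in a shell variable, so it is lost when the function runs in a
subshell such as `$(…)` or in a new session.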

## Gotchas

- `--budget` is in the major unit of the ad account's currency (see `meta accounts` output), e.g. `--budget 50` on a USD account means 50 dollars, not 50 cents.
- `OUTCOME_SALES` without `--pixel` publishes but cripples optimization — recommend a pixel.
- Video designs need a thumbnail; the backend resolves it from the design row automatically.
- Design ids must belong to the logged-in user — others are rejected with 403.
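
The pixel gotcha is easy to miss because the publish still goes through, so a
pre-flight check on the arguments can catch it first. This is a minimal sketch:
`check_pixel` is a hypothetical helper, and it assumes flags use the
space-separated `--flag value` form shown in the flow examples.

```bash
# Hypothetical helper: warn and return 1 when OUTCOME_SALES has no --pixel.
check_pixel() {
  objective="" has_pixel=0
  while [ $# -gt 0 ]; do
    case "$1" in
      --objective) objective=${2:-} ;;   # assumption: value is the next argument
      --pixel)     has_pixel=1 ;;
    esac
    shift
  done
  if [ "$objective" = OUTCOME_SALES ] && [ "$has_pixel" -eq 0 ]; then
    echo "OUTCOME_SALES without --pixel: see 'quickdesign meta pixels --account act_X'" >&2
    return 1
  fi
}
```

Pass it the same arguments you are about to give `meta publish`, and treat a
non-zero result as a cue to recommend a pixel to the user.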
