---
name: Multi-segment prompts describe first-frame composition, NOT camera motion
description: For multi-segment Seedance R2V videos, each segment's prompt should describe the starting framing/composition (wide / medium / close / over-the-shoulder), not a camera-motion arc (slow zoom-in, pull-back, static hold). Camera-motion language is unreliable across segments and adds prompt noise. Seedance produces natural micro-motion (breathing, head turns, gestures) on its own, so let it.
---

In multi-segment UGC videos, the cut between segments is the moment the viewer's eye lands somewhere new. **What matters is where each segment STARTS visually**, because that first frame becomes the new shot. Camera-motion direction within a 4-15 second segment is ignored, randomized, or applied inconsistently from one Seedance call to the next.

## What to write in the prompt

**Do:** describe the starting framing as a still composition.
- "Medium shot framing chest-up"
- "Close-up framing of her face, framed upper-chest to top of head"
- "Over-the-shoulder, with the laptop screen visible in foreground"
- "Wide shot, full body in frame, environment dominant"
- "Vertical 9:16 selfie POV — face fills the upper two-thirds of the frame"

**Don't:** describe camera motion direction.
- ❌ "The camera slowly zooms in toward her face throughout the shot"
- ❌ "Slow push-in motion"
- ❌ "Static camera holding the position steady"
- ❌ "The camera pulls back gradually"

Seedance R2V already adds natural micro-motion (subject breathing, slight head turns, hand gestures, ambient parallax). Explicit camera-motion direction fails in one or more of these ways:
- Gets ignored (Seedance picks its own motion anyway)
- Gets randomized (3 segments come out with 3 visibly different motion personalities)
- Adds prompt noise that competes with the actual scene description and quoted speech
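
The "Don't" list can be turned into a quick pre-flight check on a drafted prompt. This is a minimal sketch, not part of Seedance or this skill: `find_camera_motion` is a hypothetical helper, the phrase list is an assumed, non-exhaustive one seeded from this doc's examples, and it assumes spoken lines are wrapped in straight double quotes.

```python
import re

# Assumption: non-exhaustive phrase list seeded from the "Don't" examples.
CAMERA_MOTION = re.compile(
    r"\b(?:zoom(?:s|ing)?[- ](?:in|out)"
    r"|push(?:es|ing)?[- ]in"
    r"|pull(?:s|ing)?[- ]back"
    r"|static camera)\b",
    re.IGNORECASE,
)


def find_camera_motion(prompt: str) -> list[str]:
    """Hypothetical helper: return camera-motion phrases found in a prompt."""
    # Blank out double-quoted speech so dialogue is never flagged.
    unquoted = re.sub(r'"[^"]*"', " ", prompt)
    return [m.group(0).lower() for m in CAMERA_MOTION.finditer(unquoted)]


print(find_camera_motion("The camera pulls back gradually"))  # ['pulls back']
print(find_camera_motion("Medium shot framing chest-up"))     # []
```

Treat a hit as a reason to re-read the line rather than a hard failure: a character action like "she pulls back her hair" also matches.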

## Why this matters for multi-segment concat

When you cut Seg 1 → Seg 2 → Seg 3:
- The viewer's eye snaps to wherever frame 1 of Seg N+1 lands
- If that frame has meaningfully different framing (medium → close-up), the cut reads as cinematography
- Within-segment motion (the 4-15s of micro-movement) is decoration and doesn't define the cut

So prompt design comes down to this: **pick the starting frame for each segment** and let Seedance handle the rest.
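
One way to see this: the list of starting frames alone predicts which cuts will read as an angle change. A rough sketch, assuming each segment roughly keeps its starting framing until the cut and that two framings differ when their text differs; `framing_changes` is a hypothetical name.

```python
def framing_changes(first_frames: list[str]) -> list[bool]:
    """Hypothetical helper: one flag per cut, True if the framing changes."""
    # Assumption: plain text comparison stands in for "meaningfully different".
    normalized = [frame.strip().lower() for frame in first_frames]
    # Pair each segment with the next one: N segments give N - 1 cuts.
    return [prev != nxt for prev, nxt in zip(normalized, normalized[1:])]


print(framing_changes(["medium", "close-up", "close-up"]))  # [True, False]
```

Within-segment motion is not an input here, which mirrors the point that it doesn't define the cut.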

## When motion IS appropriate to mention

Subtle, action-driven motion descriptions tied to a specific beat are fine — they're action lines, not camera direction:

✅ "Around the third second she lowers her hand from the wall, takes a small step back" — character motion, not camera motion.

✅ "Her head turns toward the camera with a soft smile" — character motion.

❌ "The camera slowly orbits around her" — pure camera direction, unreliable.

The distinction: action lines describe what the subject does (Seedance respects these well); camera-motion lines describe how the lens moves (Seedance ignores or randomizes these).
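
In practice the test is who is doing the moving, not whether the word "camera" appears. A rough heuristic sketch of that test, assuming the camera is the subject when "camera" or "lens" opens a clause; `is_camera_direction` and the list of clause openers are illustrative assumptions, not real grammar parsing.

```python
import re

# Assumption: a clause opens at the start of the line, after . , ;
# or after "as" / "while" / "then".
LENS_AS_SUBJECT = re.compile(
    r"(?:^|[.,;]\s*|\b(?:as|while|then)\s+)(?:the\s+)?(?:camera|lens)\b",
    re.IGNORECASE,
)


def is_camera_direction(line: str) -> bool:
    """Hypothetical helper: True if the camera or lens opens a clause."""
    return LENS_AS_SUBJECT.search(line.strip()) is not None


print(is_camera_direction("Her head turns toward the camera with a soft smile"))  # False
print(is_camera_direction("The camera slowly orbits around her"))                 # True
```

"Toward the camera" passes because the camera is only the target of her movement. Subject-less directions such as "Slow push-in motion" slip past this check and still need a manual read.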

## How to apply

**Default (documentary / casual UGC): all segments share the same framing.** Per SKILL.md cardinal rule #10, don't change camera angle / distance between segments unless the user explicitly asks. A street interview / kitchen demo / founder POV reads as one camera point — the cut is the gesture or line, not the angle. The "framing progression" example below is for the **explicit opt-in case** ("cinematic angle changes", "alternate angles each segment", "cut to close-up at the punchline"). Don't apply it silently.

```
─── Default (DO THIS by default) ────────────────────
Seg 1 first frame: "Medium shot framing chest-up, eye-level"
Seg 2 first frame: "Medium shot framing chest-up, eye-level"  (same as Seg 1)
Seg 3 first frame: "Medium shot framing chest-up, eye-level"  (same as Seg 1)

─── Cinematic progression (ONLY on explicit request) ─
Seg 1 first frame: "Wide medium shot framing chest-up, environment visible"
Seg 2 first frame: "Medium close-up framing shoulders to top of head"
Seg 3 first frame: "Close-up framing face only, eyes and mouth dominant"
```
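
The default-versus-opt-in rule can be sketched as a small planner that reuses the framing strings above. `plan_first_frames` and `cinematic_requested` are hypothetical names, and holding the tightest framing past the third segment is an assumption, since the example only covers three.

```python
DEFAULT_FRAME = "Medium shot framing chest-up, eye-level"
CINEMATIC_FRAMES = [
    "Wide medium shot framing chest-up, environment visible",
    "Medium close-up framing shoulders to top of head",
    "Close-up framing face only, eyes and mouth dominant",
]


def plan_first_frames(n_segments: int, cinematic_requested: bool = False) -> list[str]:
    """Hypothetical helper: choose the first-frame line for each segment."""
    if not cinematic_requested:
        # Default: every segment repeats the same framing verbatim.
        return [DEFAULT_FRAME] * n_segments
    # Assumption: segments beyond the third stay on the tightest framing.
    last = len(CINEMATIC_FRAMES) - 1
    return [CINEMATIC_FRAMES[min(i, last)] for i in range(n_segments)]
```

Defaulting the flag to `False` means the progression only appears when the caller passes along an explicit user request.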

After its first-frame line, each segment's prompt continues with: identity anchor (`@Image1`) + scene/setting (with the "in the same exact setting" pin if location continuity matters) + action line + quoted speech + lighting/format. **No camera-motion verbs** in either the default or the cinematic case.
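
That ordering can be sketched as a simple prompt builder. `Segment`, `build_prompt`, the one-part-per-line layout, and the sample scene, speech, and lighting text are all illustrative assumptions, not a format Seedance requires.

```python
from dataclasses import dataclass


@dataclass
class Segment:
    """Hypothetical container. It deliberately has no camera-motion field."""
    first_frame: str
    scene: str
    action: str
    speech: str


def build_prompt(seg: Segment, look: str, pin_location: bool = False) -> str:
    """Hypothetical helper: join the parts in the order listed above."""
    scene = seg.scene
    if pin_location:
        # Add the pin only when location continuity matters.
        scene += ", in the same exact setting"
    parts = [seg.first_frame, "@Image1", scene, seg.action, f'"{seg.speech}"', look]
    # Assumption: one part per line.
    return "\n".join(parts)


# Sample scene, speech, and lighting text are placeholders.
seg2 = Segment(
    first_frame="Medium shot framing chest-up, eye-level",
    scene="Standing in a small kitchen",
    action="Her head turns toward the camera with a soft smile",
    speech="This is the part that surprised me",
)
print(build_prompt(seg2, look="Soft window light, vertical 9:16", pin_location=True))
```

Leaving camera motion out of the data shape means there is no slot to fill with it by habit; movement can only enter through the subject's action line.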
