---
name: Multi-reference image pattern — pass every relevant photo as a separate reference, not as words
description: Both nano-banana-2 (image edit) and Seedance 2.0 R2V (video generate) accept multiple reference images via repeatable `--reference-image` flags. The model reasons over them in order as `@Image1`, `@Image2`, `@Image3`. Always pass photos that the agent has — describing them in prompt text as a substitute is a regression.
---

Both `quickdesign image generate --model nano-banana-2` and `quickdesign video generate --provider seedance` accept multiple reference images. The model reasons over them in submission order: first ref = `@Image1`, second = `@Image2`, etc. The prompt then refers to them by label, not by description.
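
Because labels come from position, it can help to print the mapping before writing the prompt. A minimal sketch, where `ref_labels` is a hypothetical helper (not part of the CLI) and the file names are placeholders:

```bash
# Hypothetical helper: print the label each file gets, following the rule that
# the Nth --reference-image becomes @ImageN.
ref_labels() {
  local i=1 path
  for path in "$@"; do
    printf '@Image%d = %s\n' "$i" "$path"
    i=$((i + 1))
  done
}

ref_labels avatar.jpg product-side.jpg product-top.jpg
# @Image1 = avatar.jpg
# @Image2 = product-side.jpg
# @Image3 = product-top.jpg
```

Reordering the flags renumbers the labels, so re-check the prompt whenever the reference list changes.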

**Hard rule:** if the user has uploaded multiple photos of the same subject (a product from front + top + detail, an actor in two outfits, a setting from two angles), pass ALL of them as references. Describing the extra photos in prose instead of passing them is a regression: the model has to guess what the prose meant, and it almost always invents details that don't match what the user has.

## Why this matters

When the user gives you a product photo and you describe it in words ("beige sneaker with suede toe and ripstop body"), the model paints a *generic* sneaker that fits the description but is not the actual product. The stitching pattern, sole color, lace weave, and brand-specific silhouette are all guessed. For a UGC product ad that is a failure: the rendered shoe doesn't look like the user's shoe.

Instead, pass the product image as `@Image2` and prompt: *"render the held shoe to match @Image2 exactly: replicate textures, stitching, sole color, lace pattern. Do not invent details."* The model then works from the reference pixels rather than imagining the product.

The same principle applies to multi-angle products: front + top + insole detail = `@Image2`, `@Image3`, `@Image4`. Each carries information the others don't.
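
One way to make sure no angle goes unnamed is to generate the match clause from the number of product photos. This is a sketch: `product_clause` is a hypothetical helper, and it assumes `@Image1` is the subject, so product angles start at `@Image2`.

```bash
# Hypothetical helper: build a "match these angles" clause.
# Assumption: @Image1 is the subject, so product refs occupy @Image2 onward.
product_clause() {
  local noun="$1" count="$2" n=2 labels=""
  while [ "$n" -le $((count + 1)) ]; do
    # Add the " / " separator only once labels is non-empty.
    labels="${labels:+$labels / }@Image$n"
    n=$((n + 1))
  done
  printf 'render the held %s to match %s exactly. Do not invent details.\n' "$noun" "$labels"
}

# front + top + insole detail
product_clause shoe 3
# render the held shoe to match @Image2 / @Image3 / @Image4 exactly. Do not invent details.
```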

## CLI invocation

### Image edit (nano-banana-2 — multi-ref banana edit)

```bash
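# @Image1 → identity (avatar.jpg)
# @Image2 → product hero (product-side.jpg)
# @Image3 → product detail (product-top.jpg)
# Comments stay above the command: "\" only continues a line when it is the last character.
quickdesign image generate \
  --model nano-banana-2 \
  --reference-image /path/to/avatar.jpg \
  --reference-image /path/to/product-side.jpg \
  --reference-image /path/to/product-top.jpg \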
  --aspect-ratio 9:16 \
  --resolution 2K \
  --prompt "@Image1 holds a sneaker matching @Image2 exactly (replicate the stitching pattern visible in @Image3)..." \
  -o ./edit.png --wait
```

Up to ~5 references work well. Beyond that, the model starts ignoring the subtler ones, so pick the most informative angles.
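
When the number of photos varies per job, a small wrapper can expand a file list into repeated `--reference-image` flags. A minimal sketch: `banana_edit` is a hypothetical name, the flags are the ones from the command above, and treating ~5 as a hard stop is an assumption made here, not a CLI limit.

```bash
# Hypothetical wrapper: banana_edit PROMPT OUTPUT REF...
banana_edit() {
  local prompt="$1" out="$2" path
  shift 2

  # Assumption: refuse more than 5 refs so the caller picks the best angles.
  if [ "$#" -gt 5 ]; then
    echo "banana_edit: got $# references, trim to the 5 most informative" >&2
    return 1
  fi

  # Rewrite "a b" into "--reference-image a --reference-image b", keeping order:
  # drop each path from the front and append it, with its flag, at the end.
  for path in "$@"; do
    shift
    set -- "$@" --reference-image "$path"
  done

  quickdesign image generate --model nano-banana-2 "$@" \
    --aspect-ratio 9:16 --resolution 2K \
    --prompt "$prompt" -o "$out" --wait
}
```

For example: `banana_edit "Edit @Image1: add the sneaker from @Image2." ./edit.png avatar.jpg product-side.jpg`. Failing loudly is safer than silently truncating the list, since truncation could leave the prompt naming a label that no longer exists.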

### Video generate (Seedance R2V — multi-ref to reduce in-motion drift)

For UGC product ads, pass BOTH the banana edit (subject and product composited together) AND the raw product photos as references. The banana edit is `@Image1`, the action anchor. The raw product photos are `@Image2` and `@Image3`, pixel anchors that keep the product from drifting or picking up hallucinated details during 12s of motion.

```bash
# @Image1 → action / pose / setting (banana-edit.png)
# @Image2 → product pixel anchor (product-side.jpg)
# @Image3 → product detail anchor (product-top.jpg)
quickdesign video generate \
  --provider seedance \
  --reference-image /path/to/banana-edit.png \
  --reference-image /path/to/product-side.jpg \
  --reference-image /path/to/product-top.jpg \
  --duration 12 \
  --aspect-ratio 9:16 --resolution 1080p \
  --prompt "@Image1 — UGC selfie. The held shoe matches @Image2 / @Image3 exactly. The woman speaks: \"...\"" \
  -o ./seg.mp4 --wait
```

The product anchors don't dominate the action: Seedance treats them as identity locks for the prop. This is the same pattern as `audio_urls` for voice continuity, applied to visual identity.
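
Chained together, the two steps swap only `@Image1`; the product photos keep their slots. A rough sketch, where `ugc_clip` and both prompt strings are hypothetical:

```bash
# Hypothetical pipeline: ugc_clip AVATAR PRODUCT_SIDE PRODUCT_TOP
ugc_clip() {
  local avatar="$1" side="$2" top="$3" edit="./edit.png"

  # Step 1: @Image1 is the raw avatar, @Image2 / @Image3 are the product photos.
  quickdesign image generate --model nano-banana-2 \
    --reference-image "$avatar" --reference-image "$side" --reference-image "$top" \
    --aspect-ratio 9:16 --resolution 2K \
    --prompt "Edit @Image1: add a held sneaker matching @Image2 / @Image3 exactly." \
    -o "$edit" --wait

  # Step 2: the edit takes over @Image1; the same product photos are passed again.
  quickdesign video generate --provider seedance \
    --reference-image "$edit" --reference-image "$side" --reference-image "$top" \
    --duration 12 --aspect-ratio 9:16 --resolution 1080p \
    --prompt "@Image1: UGC selfie. The held shoe matches @Image2 / @Image3 exactly." \
    -o ./seg.mp4 --wait
}
```

Keeping the product photos in the same positions means `@Image2` / `@Image3` refer to the same files in both prompts.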

## When to skip multi-ref

- **Pure talking-head with no prop**: just the avatar selfie as `@Image1`. The action is "person talks at camera," no product or accessory in frame. Multi-ref adds noise.
- **Brand mood reference is generic**: don't pass random pretty photos as "style references". The model treats every reference as something to anchor on, not as inspiration. Use prompt text for vibe and references for pixel-accurate identity.
- **You only have one good photo of the subject**: don't pass tiny / blurry / partial-body photos as filler. Quality over quantity.
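
The "tiny filler" case can be partly screened by script. This sketch uses file size as a crude stand-in for image quality; `keep_usable_refs` and the byte threshold are assumptions, not anything the CLI provides.

```bash
# Hypothetical filter: keep_usable_refs MIN_BYTES FILE...
# Assumption: a very small file is probably a thumbnail and a poor reference.
keep_usable_refs() {
  local min_bytes="$1" path size
  shift
  for path in "$@"; do
    # The arithmetic expansion strips any padding wc adds to the count.
    size=$(( $(wc -c < "$path") ))
    if [ "$size" -ge "$min_bytes" ]; then
      printf '%s\n' "$path"
    else
      echo "skipping $path ($size bytes)" >&2
    fi
  done
}
```

For example: `keep_usable_refs 50000 product-side.jpg product-top.jpg`. Size says nothing about blur or partial-body crops, so those still need a visual check.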

## Common mistakes

1. **Passing the avatar twice as @Image1 and @Image2** to strengthen identity. It doesn't help; it only confuses the model. One identity reference is enough.
2. **Describing the product in prose AND passing it as @Image2.** Drop the description: let the reference define the product and keep the prose for action and setting. Verbose prose dilutes the reference signal (same principle as `../models/seedance-2.0-r2v.md`).
3. **Forgetting to use the `@ImageN` label in the prompt.** Just attaching multiple images doesn't tell the model how to use them. Be explicit: `"@Image1 holds @Image2 / @Image3 in her right hand."`
4. **Single-image edit when the user gave multiple product photos.** This is the regression cited above. Always check what the user uploaded BEFORE drafting the prompt — if they sent 3 product angles, use 3 product angles.
5. **Compose-style verbs that trigger fresh-frame regeneration.** Even with multi-ref, if the prompt opens with "Compose a vertical 9:16 frame...", banana generates a new, AI-looking image instead of editing the avatar. For UGC, use edit-style verbs (`Edit @Image1: add ...`); see `./avatar-edit-not-regenerate.md`.
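
Mistake 1 can also happen by accident when the same upload is saved under two names. A minimal sketch of a check, where `find_duplicate_refs` is a hypothetical helper that compares every pair of files with `cmp`:

```bash
# Hypothetical check: report pairs of references that are byte-identical.
find_duplicate_refs() {
  local i=1 j first other
  while [ "$#" -gt 1 ]; do
    first="$1"
    shift
    j=$((i + 1))
    # Compare @Image$i against every later reference.
    for other in "$@"; do
      if cmp -s "$first" "$other"; then
        printf '@Image%d and @Image%d are identical\n' "$i" "$j"
      fi
      j=$((j + 1))
    done
    i=$((i + 1))
  done
}
```

For example: `find_duplicate_refs avatar.jpg product-side.jpg product-top.jpg` prints nothing when all three files differ. A resized or re-encoded copy of the avatar would slip past this check.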

## Checklist before generating

- [ ] What references did the user actually upload? (re-scan their messages)
- [ ] Subject identity → 1 reference
- [ ] Product / prop → as many angles as the user provided (typically 1-3)
- [ ] Is every reference named by its `@ImageN` label in the prompt?
- [ ] Does the prose describe things the references already show? (if so, cut it and let the references do the work)
- [ ] Is the prompt edit-style (`Edit @Image1: ...`) rather than compose-style (`Compose a frame...`)? Compose triggers regen and loses avatar authenticity.
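
The label and verb items above are mechanical enough to script. A sketch where `preflight` is a hypothetical helper, and "compose-style" follows the triggers listed in `./avatar-edit-not-regenerate.md`.

```bash
# Hypothetical check: preflight REF_COUNT PROMPT. Returns 1 if anything is off.
preflight() {
  local count="$1" prompt="$2" n=1 rc=0 label

  # Every attached reference must be named; [^0-9] keeps @Image1 from matching @Image10.
  while [ "$n" -le "$count" ]; do
    if ! printf '%s\n' "$prompt" | grep -Eq "@Image${n}([^0-9]|\$)"; then
      echo "missing label: @Image$n"
      rc=1
    fi
    n=$((n + 1))
  done

  # Every label in the prompt must have a reference behind it.
  for label in $(printf '%s\n' "$prompt" | grep -Eo '@Image[0-9]+' | sort -u); do
    if [ "${label#@Image}" -gt "$count" ]; then
      echo "no reference for $label"
      rc=1
    fi
  done

  # Compose-style triggers: the listed opening verbs, plus the creator-clip phrase.
  case "$prompt" in
    [Cc]ompose*|[Gg]enerate*|[Cc]reate*|[Rr]ender*|[Pp]roduce*|[Bb]uild*|*"Photo-realistic Instagram/TikTok creator clip aesthetic"*)
      echo "prompt is compose-style"; rc=1 ;;
  esac
  return "$rc"
}

preflight 3 "Compose a frame with @Image1 holding @Image2." || echo "fix the prompt first"
# missing label: @Image3
# prompt is compose-style
# fix the prompt first
```

The remaining items (what the user uploaded, what the prose duplicates) still need a read-through.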
