---
name: Multi-segment videos need a planned narrative arc — open / reveal / close
description: Don't write 3 isolated micro-action prompts. Plan a 3-beat storyline first (open → reveal → close), then write each segment's action line to advance its beat. The reference image carries identity/setting/style; the setting pin handles location continuity. Action descriptions implicitly cover prop state (if the action says "she bites the crystal", the crystal is present; if it says "mouth empty", it's gone) unless the reference image contradicts them, in which case the reference wins. Closer segments need an action-loaded reference and motion-verb prompts, not a still-life reference.
---

Three connected layers keep a multi-segment commercial coherent:

1. **Reference image** — locks identity, wardrobe, location aesthetic, lighting feel.
2. **`--reference-audio`** — locks voice character across segments (see `voice-continuity.md`).
3. **Narrative arc** — the planned 3-beat storyline that gives the cuts meaning.

The setting pin (`"in the same exact setting throughout — <specific scene tokens>"`) covers location continuity. Each segment's action description covers prop/accessory state: Seedance follows the prescribed action, so what the action line names ends up in the visual, provided the reference image doesn't contradict it.
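
A minimal sketch of applying the pin, assuming the prompt is a single string with the pin appended after the action line. The `setting_pin` helper, the comma-joined token format, and the scene tokens are hypothetical; only the pin wording comes from this page.

```python
# Pin wording quoted from this page; \u2014 is the dash inside it.
PIN_TEMPLATE = "in the same exact setting throughout \u2014 {tokens}"


def setting_pin(scene_tokens: list[str]) -> str:
    """Hypothetical helper: fill the pin template with comma-joined scene tokens."""
    return PIN_TEMPLATE.format(tokens=", ".join(scene_tokens))


# Assumption: these scene tokens are invented for illustration.
pin = setting_pin(["white marble studio", "soft window light from the left"])

actions = [
    "She holds the crystal between her teeth.",
    "She bites down and the crystal cracks.",
]

# Build the pin once and reuse it, so every segment ends with the same text.
prompts = [f"{action} {pin}" for action in actions]
```

Building the pin once avoids small wording drift between segments that could describe a slightly different location.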

**Important nuance**: when the desired state in a segment **conflicts** with the reference image, **the reference image wins**. An action description like "mouth is now empty, no crystal visible" cannot reliably override a reference image that shows the crystal in the mouth. Seedance treats the reference as a strong visual anchor, not just a style hint.
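
One way to catch these conflicts while planning is to write down what the reference shows and what the segment needs, then compare the two. This is a rough sketch, assuming both states are annotated by hand as attribute/value pairs; `find_conflicts` and the attribute names are hypothetical and nothing here inspects the image itself.

```python
def find_conflicts(reference: dict[str, str], wanted: dict[str, str]) -> set[str]:
    """Hypothetical helper: attributes where the segment contradicts the reference.

    Attributes missing from `reference` are not conflicts, because the
    reference has nothing to override there.
    """
    return {
        attr
        for attr, value in wanted.items()
        if attr in reference and reference[attr] != value
    }


# Assumption: hand-written annotations with invented attribute names.
reference_state = {"mouth": "crystal", "glasses": "on"}
segment_state = {"mouth": "empty", "glasses": "on", "gaze": "to lens"}

at_risk = find_conflicts(reference_state, segment_state)  # {"mouth"}
```

Any attribute in `at_risk` is one the action line alone is unlikely to change.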

## Decision tree — when to generate a per-segment reference image

Before drafting prompts, walk through this decision per segment:

### 1. Is this a pure talking-head segment?

(The model speaks or a voiceover plays, with no major prop or pose change from the previous segment.)

→ **No new image. Reuse the source reference image.** If every segment is like this, a single reference works for the whole video. This covers the typical case (a UGC promo where the model just speaks across segments). Cost: 0 image edits.

### 2. Does the segment require a state different from what the source reference shows?

For example: source has a crystal in mouth, this segment needs an empty mouth; or source has glasses on, this segment needs glasses off; or source has hands at sides, this segment needs hands holding a product up.

→ **If the state change is significant and the reference contradicts it, generate a state-matched reference via nano-banana-2 for THAT segment.** Cost: ~24cr per edit at 2K. Without it, the action description loses to the reference image and the state break is visible at the cut.

### 3. Borderline / ambiguous?

E.g. "she removes the sunglasses partway through" — reference shows glasses on, action shows them coming off mid-shot. Could go either way.

→ **Ask the user before burning credit.** Surface the question in the plan summary: "Seg 2 needs glasses-off at the close. Source has glasses on. Generate a glasses-off reference image (~24cr) or trust the action line and risk the reference winning?" Let them pick.
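
The three questions above can be sketched as one function. The `Segment` fields, `RefDecision`, and `decide` are hypothetical names. Two rules are assumptions rather than something this page states: a segment that doesn't contradict the reference reuses it, and any contradiction that is minor or happens mid-shot counts as borderline.

```python
from dataclasses import dataclass
from enum import Enum


class RefDecision(Enum):
    """Hypothetical labels for the three outcomes of the decision tree."""
    REUSE_SOURCE = "reuse the source reference"
    GENERATE = "generate a state-matched reference"
    ASK_USER = "ask the user"


@dataclass(frozen=True)
class Segment:
    """Hypothetical per-segment flags, filled in by hand during planning."""
    talking_head_only: bool = False
    contradicts_reference: bool = False
    significant_change: bool = False
    change_is_mid_shot: bool = False


def decide(seg: Segment) -> RefDecision:
    # Question 1: pure talking head needs no new image.
    if seg.talking_head_only:
        return RefDecision.REUSE_SOURCE
    # Assumption: with no contradiction, the source reference is still safe.
    if not seg.contradicts_reference:
        return RefDecision.REUSE_SOURCE
    # Question 2: a significant contradiction that holds for the whole segment.
    if seg.significant_change and not seg.change_is_mid_shot:
        return RefDecision.GENERATE
    # Question 3 (assumption): remaining contradictions are borderline.
    return RefDecision.ASK_USER


empty_mouth = Segment(contradicts_reference=True, significant_change=True)
glasses_off = Segment(
    contradicts_reference=True, significant_change=True, change_is_mid_shot=True
)
```

Here `decide(empty_mouth)` returns `GENERATE`, while `decide(glasses_off)` returns `ASK_USER` because the change happens partway through the shot.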

## Worst case — every segment a different state

A 3-segment video where each segment requires a distinct prop/pose state can need 3 separate nano-banana edits. Cost: ~72cr in image edits + 3 R2V calls. Surface this in the plan summary so the user can choose to simplify the arc if cost is a concern.
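
A small sketch of the estimate to put in the plan summary. The ~24cr figure comes from this page; `estimate` and the state labels are hypothetical, and it assumes one R2V call per segment and that segments needing the same state can share one generated reference.

```python
EDIT_COST_CR = 24  # approximate cost per nano-banana-2 edit at 2K, per this page


def estimate(source_state: str, segment_states: list[str]) -> dict[str, int]:
    """Hypothetical helper: count image edits, their credits, and R2V calls."""
    # Assumption: one edit per distinct state that differs from the source.
    edits = len(set(segment_states) - {source_state})
    return {
        "image_edits": edits,
        "edit_credits": edits * EDIT_COST_CR,
        "r2v_calls": len(segment_states),  # assumption: one call per segment
    }


# State labels are invented for illustration.
worst = estimate("hands at sides", ["pointing", "holding bottle", "waving"])
simpler = estimate("hands at sides", ["hands at sides", "waving", "waving"])
```

`worst` comes to 3 edits (~72cr). `simpler` needs only 1 edit (~24cr), since Seg 1 matches the source and the other two segments share a state.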

## Plan a 3-beat arc before writing prompts

Editorial commercials work because there is **a planned beat progression**:

- **Open** (Seg 1): subject is doing something specific that hooks attention. Posture / gaze / action that establishes the world.
- **Reveal** (Seg 2): the punchline beat. The visual changes meaningfully: a movement, a turn, a prop shift, or something new entering the frame. Segment 2 must EARN its existence with a beat change.
- **Close** (Seg 3): resolution / payoff. Calls back to the open, lands the CTA, leaves the viewer with the brand mark.

Examples for an editorial perfume promo:

| Arc | Seg 1 (open) | Seg 2 (reveal) | Seg 3 (close) |
|---|---|---|---|
| A — gaze arc | Looks off-camera, brand-side | Slowly turns to lock eyes with lens | Holds gaze, slight smile |
| B — prop interaction | Crystal between teeth, stillness | Bites down → crystal cracks → chews fragments | Mouth empty, slow swallow, faint smile |
| C — product arc | No bottle, neutral pose | Bottle enters frame from below, near lips | Bottle held at chest, label readable |

Pick ONE arc and make sure each prompt's action line advances that arc's beat for its segment. Don't write three independent micro-actions: they give Seedance no through-line, and you get random gestures.
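
A minimal sketch of enforcing "one arc" by selecting a whole table row rather than mixing cells. The beat text is copied from rows A and C of the table; `ARCS`, `storyline`, and the output format are hypothetical.

```python
BEATS = ("open", "reveal", "close")

# Hypothetical lookup table; the beat text is copied from the perfume examples.
ARCS = {
    "A": (
        "Looks off-camera, brand-side",
        "Slowly turns to lock eyes with lens",
        "Holds gaze, slight smile",
    ),
    "C": (
        "No bottle, neutral pose",
        "Bottle enters frame from below, near lips",
        "Bottle held at chest, label readable",
    ),
}


def storyline(arc_id: str) -> list[str]:
    """Hypothetical helper: one line per segment, all taken from the same arc."""
    return [
        f"Seg {number} ({beat}): {text}"
        for number, (beat, text) in enumerate(zip(BEATS, ARCS[arc_id]), start=1)
    ]


lines = storyline("C")
```

Because the function takes a single arc key, a gaze-arc open can't end up paired with a product-arc close.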

For voiceover commercials (the model does not speak on camera), the arc lives in **gaze / posture / prop**, not in mouth movement.

## Cardinal rule for the closer segment

**Don't use a "still life" reference image for the closer.** If the reference shows the subject already in their final pose (lying down, fully relaxed, hands at sides, mouth closed), Seedance has nowhere to go — it produces 11s of frozen output that looks dead.

The closer needs:

- **Action-loaded reference**: subject mid-gesture (pointing at something, mid-stride, head turning, hand reaching toward an object). Generate via nano-banana-2 if needed.
- **Motion-verb action lines**: concrete movement, such as "She lowers her hand from the wall, takes a small step back, and gives a soft shrug-smile". Not "she quietly looks at the wall, camera holds steady", which is a recipe for a frozen shot.

A closer that amounts to "subject doing nothing in their final pose" produces dead output. Always end the closer on a small movement payoff.
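
Both requirements can be approximated with a keyword check before generation. This is only a rough sketch: `lint_closer` is hypothetical, the word lists are assumptions seeded from the examples on this page and are far from complete, and whether the reference is a final pose is a flag set by hand.

```python
import re

# Assumption: small, incomplete word lists seeded from this page's examples.
MOTION_WORDS = {"lowers", "step", "steps", "turns", "points", "reaches", "waves", "shrug"}
FROZEN_PHRASES = ("quietly looks", "holds steady")


def lint_closer(action: str, reference_is_final_pose: bool) -> list[str]:
    """Hypothetical helper: return warnings for a closer likely to render frozen."""
    text = action.lower()
    words = set(re.findall(r"[a-z]+", text))
    warnings = []
    if reference_is_final_pose:
        warnings.append("reference is a final pose")
    if not words & MOTION_WORDS:
        warnings.append("no motion word in the action line")
    # Flag each known frozen phrase that appears as a substring.
    warnings.extend(f"frozen phrase: {p}" for p in FROZEN_PHRASES if p in text)
    return warnings


good = lint_closer(
    "She lowers her hand from the wall, takes a small step back, "
    "and gives a soft shrug-smile",
    reference_is_final_pose=False,
)
bad = lint_closer(
    "she quietly looks at the wall, camera holds steady",
    reference_is_final_pose=True,
)
```

`good` is empty, while `bad` collects four warnings. An empty result only means no known pattern matched, so still read the action line yourself.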

## How to apply

1. **Storyline first.** Before drafting prompts, write a one-line beat per segment ("Seg 1: pointing at the panda. Seg 2: hand drops, turns to camera. Seg 3: smiles, slight wave."). Surface this in the plan summary so the user can okay or redirect the arc before generation burns credit.
2. **One action line per segment.** Each segment's prompt has ONE prescriptive action line that names the beat, concrete enough for Seedance to render (timestamps help: "around the third second she lowers her hand…").
3. **Setting pin at the end**: `"in the same exact setting throughout — <scene tokens>"`. Handles location continuity.
4. **Don't** add a state-lock block. The action line already constrains props by what it includes/excludes; when the reference contradicts the wanted state, use a state-matched reference instead.
5. **For the closer**: never reuse a "final pose" reference. Always pair an action-loaded reference with motion-verb action lines.
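
Steps 1 to 4 can be sketched as a summary pass followed by prompt assembly. `Segment`, `plan_summary`, `build_prompts`, the `approved` flag, and the scene tokens are hypothetical; the beats are taken from step 1, and the action lines for them are invented for illustration.

```python
from dataclasses import dataclass


@dataclass(frozen=True)
class Segment:
    """Hypothetical plan entry: a short beat plus ONE action line."""
    beat: str
    action: str


def plan_summary(segments: list[Segment]) -> str:
    """Step 1: the one-line-per-segment storyline shown to the user."""
    return " ".join(f"Seg {n}: {s.beat}." for n, s in enumerate(segments, start=1))


def build_prompts(segments: list[Segment], scene_tokens: str, approved: bool) -> list[str]:
    """Steps 2 to 4: action line, then the pin, and no state-lock block."""
    if not approved:
        # Assumption: refuse to build prompts until the user approves the arc.
        raise ValueError("storyline not approved yet")
    pin = f"in the same exact setting throughout \u2014 {scene_tokens}"
    return [f"{s.action} {pin}" for s in segments]


# Action lines and scene tokens are invented for illustration.
plan = [
    Segment("pointing at the panda", "She points at the panda."),
    Segment(
        "hand drops, turns to camera",
        "Around the third second she lowers her hand and turns to camera.",
    ),
    Segment("smiles, slight wave", "She smiles and gives a slight wave."),
]
summary = plan_summary(plan)
prompts = build_prompts(plan, "gallery wall, warm evening light", approved=True)
```

Keeping the summary separate from prompt assembly means the arc can be redirected before any generation call spends credit.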
