---
name: No music score, no burned subtitles — minimal directive only
description: Seedance R2V auto-layers a music bed under voiceover and burns in hallucinated captions when prompts contain quoted speech. Add two short prompt lines to suppress both. Don't enumerate ambient sounds, since over-prescribing makes the audio feel scripted; Seedance produces natural ambient sound on its own.
---

Seedance has two off-target defaults for UGC (user-generated content): it layers a music track under the voiceover, and it burns hallucinated subtitles into the pixels. Both kill the authentic creator vibe, and both go away with two short prompt lines.

## The two lines

Add these to every R2V prompt with quoted speech. Keep them as two separate sentences, the first scoping the audio and the second scoping the visuals:

```
No music score. No subtitles or on-screen text.
```

That's it. Don't expand them, and don't list the ambient sounds you want to keep ("street noise, café chatter, dish clatter, espresso machine, footsteps"). Seedance produces natural ambient sound on its own; if you enumerate it, the model treats your list as a script and the audio comes out feeling staged. Trust the model.
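
A minimal sketch of appending the directive in code, assuming "quoted speech" means text inside straight or curly double quotes. `add_suppression` is a hypothetical helper, not part of any Seedance tooling; only the directive string comes from this doc.

```python
import re

# Verbatim directive: audio scope first, visual scope second.
SUPPRESS = "No music score. No subtitles or on-screen text."

# Assumption: quoted speech is text inside straight or curly double quotes.
QUOTED_SPEECH = re.compile(r'"[^"]+"|“[^”]+”')


def add_suppression(prompt: str) -> str:
    """Hypothetical helper: append the directive once if the prompt has speech."""
    if not QUOTED_SPEECH.search(prompt) or SUPPRESS in prompt:
        return prompt  # no speech, or the directive is already present
    return f"{prompt.rstrip()} {SUPPRESS}"


print(add_suppression('Creator in a café says "this one is my favorite".'))
```

The helper adds nothing about ambient sound: Seedance produces natural ambient on its own.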

## Skip these lines only when

- The user explicitly asks for music ("with a beat", "cinematic score", "müzikli", Turkish for "with music")
- The user explicitly asks for burned-in captions ("with subtitles", "altyazılı", Turkish for "subtitled", "TikTok-style text overlay")
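
These exceptions can be sketched as a phrase check, assuming each request drops only its matching sentence (asking for music leaves the subtitle line in place, and vice versa). `directive_for` is a hypothetical name, and the cue lists hold only the example phrases from this section.

```python
# Example phrases from this section, lowercased; not an exhaustive list.
MUSIC_CUES = ("with a beat", "cinematic score", "müzikli")
CAPTION_CUES = ("with subtitles", "altyazılı", "tiktok-style text overlay")


def directive_for(request: str) -> str:
    """Hypothetical helper: return the suppression sentences still needed."""
    text = request.casefold()
    lines = []
    # Assumption: each opt-in removes only its own sentence.
    if not any(cue in text for cue in MUSIC_CUES):
        lines.append("No music score.")
    if not any(cue in text for cue in CAPTION_CUES):
        lines.append("No subtitles or on-screen text.")
    return " ".join(lines)


print(directive_for("Unboxing clip with a beat"))
```

Plain substring matching ignores negation ("no cinematic score" still counts as a music request), so treat a match as a hint to read the request, not as a final decision.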

## Subtitle pin for text-bearing reference images

If the reference image contains text (signage, product packaging, a mural with words), Seedance sometimes redraws that text as a caption-style overlay. Add one explicit pin in addition to the two standard lines:

```
Only the text that exists in @Image1 itself — no additional text overlays.
```
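
A small sketch of how the pin stacks on top of the standard directive instead of replacing it. `prompt_tail` and `reference_has_text` are hypothetical names, and the sketch assumes you have already checked the image for text yourself (no detection happens here).

```python
STANDARD = "No music score. No subtitles or on-screen text."
# Verbatim pin; \u2014 is the dash character in its wording.
TEXT_PIN = (
    "Only the text that exists in @Image1 itself \u2014 "
    "no additional text overlays."
)


def prompt_tail(reference_has_text: bool) -> str:
    """Hypothetical helper: closing sentences for a prompt with quoted speech."""
    parts = [STANDARD]
    # Assumption: the caller inspected @Image1 for signage, packaging, etc.
    if reference_has_text:
        parts.append(TEXT_PIN)
    return " ".join(parts)


print(prompt_tail(reference_has_text=True))
```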

## How to apply

1. Default: every R2V prompt with `--generate-audio` AND quoted speech gets the two short lines. No expanded wording, no ambient enumeration.
2. Multi-segment: include both lines in EVERY segment's prompt, because voice continuity (`--reference-audio`) doesn't carry the music/subtitle suppression from one segment to the next.
3. Plan summary: surface "music: off" and "subtitles: off" as flags the user can flip.
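
The three steps can be sketched together as follows. `Plan`, `build_prompts`, and `summary` are hypothetical names; `generate_audio` stands in for the `--generate-audio` flag. The sketch assumes that quoted speech in any one segment means every segment gets the lines, and that speech is marked with straight double quotes.

```python
import re
from dataclasses import dataclass


@dataclass
class Plan:
    """Hypothetical plan object; music and subtitles default to off."""
    segments: list[str]
    generate_audio: bool = True  # mirrors --generate-audio
    music: bool = False
    subtitles: bool = False


def build_prompts(plan: Plan) -> list[str]:
    # Assumption: speech in any segment triggers the lines for all segments.
    has_speech = any(re.search(r'"[^"]+"', s) for s in plan.segments)
    if not (plan.generate_audio and has_speech):
        return list(plan.segments)
    lines = []
    if not plan.music:
        lines.append("No music score.")
    if not plan.subtitles:
        lines.append("No subtitles or on-screen text.")
    # Repeat the lines per segment; --reference-audio doesn't carry the suppression.
    return [" ".join([s.rstrip(), *lines]) for s in plan.segments]


def summary(plan: Plan) -> str:
    """Render the two flags the user can flip."""
    state = {True: "on", False: "off"}
    return f"music: {state[plan.music]}, subtitles: {state[plan.subtitles]}"


plan = Plan(['She says "look at this".', "Close-up of the product."])
print(summary(plan))  # music: off, subtitles: off
for prompt in build_prompts(plan):
    print(prompt)
```

Driving both the prompts and the summary from the same two fields keeps what the user sees in sync with what gets sent.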
