---
name: Script preservation, gender-neutral default, duration math (Seedance 4-15s every integer)
description: When the user supplies a script, include it verbatim as quoted speech in the prompt; don't paraphrase. Use a gender-neutral subject (`The person`) unless the reference image clearly shows otherwise. Seedance 2.0 supports every integer duration from 4 to 15 seconds, so pick the tightest value that fits the segment's script (~2 words per second) instead of rounding to the 5/10/15 standard values. Cost scales linearly per second, so tight picking saves real credit.
---

When the user supplies a script (TTS-style narration text) and `--generate-audio` is on, keep the script verbatim inside the prompt as quoted speech.

## Gender-neutral default pattern

```
@Image1 in the same setting. Standing at the kitchen counter.
The person says: "<full script verbatim>".
No music score. No subtitles or on-screen text.
Vertical 9:16 format.
```

If the reference image OR the user's brief makes the gender unambiguous ("woman in glasses", "my female avatar"), use `She says: "..."` / `He says: "..."`. **Default to `The person says: "..."` when uncertain** — never assume male.

**Don't infer gender from filenames or first-name guesses.** A file called "alex_intro.png" might show a man or a woman; the safer default is `The person`.
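
A minimal sketch of this pattern as code. The `build_prompt` helper, its `confirmed_gender` parameter, and the sample script line are hypothetical; the prompt lines come from the template above. It assumes the script contains no double quotes that would need special handling.

```python
from typing import Optional

# Hypothetical mapping: only an explicitly confirmed gender changes the subject.
SUBJECTS = {"female": "She", "male": "He"}


def build_prompt(scene: str, script: str, confirmed_gender: Optional[str] = None) -> str:
    """Hypothetical helper: place the verbatim script in the default prompt pattern."""
    subject = SUBJECTS.get(confirmed_gender, "The person")  # neutral when unknown
    return "\n".join([
        scene,
        f'{subject} says: "{script}".',  # script is inserted unchanged
        "No music score. No subtitles or on-screen text.",
        "Vertical 9:16 format.",
    ])


scene = "@Image1 in the same setting. Standing at the kitchen counter."
print(build_prompt(scene, "This blender changed my mornings"))  # made-up script
```

The helper takes no filename argument, so it has no way to guess gender from one.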

## Why these rules exist

1. **Don't strip the script.** With native audio on, Seedance / Kling / Veo3 generate dialogue that matches the quoted speech in the prompt. Paraphrasing the script into a direction like "speaking enthusiastically" produces ambient sound or the wrong content.
2. **Don't assume gender.** Reference images are user-supplied, so the subject could be male, female, neutral, or even non-human. Hardcoding `He says` is a real bug when the reference is a woman.

## Seedance 2.0 supported durations

**Integer seconds 4 through 15, every value allowed:** `4, 5, 6, 7, 8, 9, 10, 11, 12, 13, 14, 15` (plus `"auto"` to let the model pick). The lower bound is 4 (NOT 1). There is no need to round up to the 5/10/15 "standard" values; pick the tightest fit.

(Legacy Seedance 1.x accepts only 5 or 10. Always use 2.0.)
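
One way to check a duration locally before submitting is sketched here. The `is_supported_duration` helper is hypothetical, and it assumes durations are held as Python integers; the type the API itself expects may differ.

```python
SUPPORTED_SECONDS = range(4, 16)  # 4 through 15 inclusive (Seedance 2.0)


def is_supported_duration(value: object) -> bool:
    """Hypothetical helper: accept "auto" or an integer from 4 to 15."""
    if value == "auto":
        return True
    # Assumption: durations are ints, so floats such as 7.0 are rejected.
    return type(value) is int and value in SUPPORTED_SECONDS


print([is_supported_duration(v) for v in (3, 4, 11, 15, 16, "auto")])
# [False, True, True, True, False, True]
```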

## Cost is linear per second (~40cr/s at 1080p R2V)

Validated empirically:

| Duration | Cost (cr) |
|---|---|
| 4-5s | 160-200 |
| 8s | 320 |
| 11s | 440 |
| 12s | 480 |
| 13s | 520 |
| 14s | 560 |
| 15s | 600 |

So **tight duration picking saves real credit**: picking 11s instead of rounding to 15s saves 160cr per segment (600 - 440). For a 3-segment ad whose tight durations average 12s, skipping the round-up to 15s saves ~360cr per video (3 × 120cr).
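
The savings arithmetic can be sketched as follows, assuming a flat 40cr/s (the approximate 1080p R2V rate above; other resolutions or modes may differ). The `cost` and `savings_vs_15s` helpers are hypothetical.

```python
CREDITS_PER_SECOND = 40  # assumption: approximate 1080p R2V rate, treated as exact


def cost(seconds: int) -> int:
    """Hypothetical helper: linear credit estimate for one segment."""
    return seconds * CREDITS_PER_SECOND


def savings_vs_15s(durations: list[int]) -> int:
    """Hypothetical helper: credits saved versus rounding every segment to 15s."""
    return sum(cost(15) - cost(d) for d in durations)


print(savings_vs_15s([11]))          # 160
print(savings_vs_15s([12, 12, 12]))  # 360
```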

## Duration picking algorithm (per segment)

1. Count words in this segment's script.
2. `raw = words / 2` (≈2 words per second, or wps, is a natural pace; 2.5 wps is faster but still natural)
3. `tight = ceil(raw)`
4. If `tight < 4` → bump to 4 (Seedance lower bound).
5. If `tight > 15` → this segment doesn't fit; split it at a sentence boundary into two segments (more if a part still exceeds 15s).
6. Use `tight` as the duration.
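
The steps above can be sketched as a small function. The name `tight_duration` is hypothetical, and it assumes words are counted by splitting on whitespace and that an oversized segment is reported by raising an error.

```python
from math import ceil

WORDS_PER_SECOND = 2
MIN_SECONDS, MAX_SECONDS = 4, 15  # Seedance 2.0 bounds


def tight_duration(script: str) -> int:
    """Hypothetical helper: tightest supported duration for one segment."""
    words = len(script.split())  # assumption: whitespace-separated words
    tight = ceil(words / WORDS_PER_SECOND)
    if tight > MAX_SECONDS:
        # Assumption: the caller handles the split at a sentence boundary.
        raise ValueError(f"{words} words need {tight}s; split this segment")
    return max(tight, MIN_SECONDS)  # bump short scripts up to the lower bound


print(tight_duration("word " * 21))  # 11 (21 / 2 = 10.5, rounded up)
print(tight_duration("word " * 5))   # 4 (3s bumped to the minimum)
```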

**Add 1-2s of padding (staying within the 15s cap) only when:**
- The action description includes a meaningful gesture/beat AFTER the speech (e.g. in "she says X, then turns to camera with a smile", the turn needs ~1s)
- The closing segment needs visual breathing room to land the CTA (add 1s for the smile/wave/product hold to register)

Don't pad just to "be safe": Seedance fits the audio to the requested duration, so extra time becomes dead air or stretched mouth movement.
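
A minimal sketch of the padding rule. The `padded_duration` helper and its flags are hypothetical, and it assumes each condition adds exactly 1s, the two add up, and the result is clipped at 15s.

```python
MAX_SECONDS = 15  # Seedance 2.0 upper bound


def padded_duration(tight: int, beat_after_speech: bool = False,
                    is_closer: bool = False) -> int:
    """Hypothetical helper: pad only for a trailing beat or a closing CTA."""
    # Assumption: 1s per condition, so padding is 0, 1, or 2 seconds.
    padding = int(beat_after_speech) + int(is_closer)
    return min(tight + padding, MAX_SECONDS)  # assumption: clip instead of re-splitting


print(padded_duration(11))                                          # 11
print(padded_duration(11, beat_after_speech=True, is_closer=True))  # 13
print(padded_duration(15, is_closer=True))                          # 15
```

Both flags default to `False`, so padding has to be requested explicitly.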

## Multi-segment splitting

If the total speech requires >15s:

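```python
from math import ceil

total_words = 60  # word count of the full script (example value)
total_seconds = ceil(total_words / 2)  # speech time at ~2 words per second
segment_count = ceil(total_seconds / 15)  # fewest segments under the 15s cap
```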

Distribute words to segments at sentence/beat boundaries, never mid-sentence. Treat `segment_count` as a minimum: uneven sentence lengths can force an extra segment. Each segment's duration follows the tight-pick algorithm above.

Example: 60-word script → 30s total speech. Split at a sentence boundary into:
- Seg 1: 28 words / 14s (560cr)
- Seg 2: 32 words / 16s, which exceeds the 15s cap; re-split as Seg 2 (16 words / 8s = 320cr) + Seg 3 (16 words / 8s = 320cr)

Total: 14s + 8s + 8s = 30s, 1200cr. Naively rounding each of the three segments to 15s would cost 1800cr, so tight picking saves 600cr.
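
One possible way to automate the split is greedy sentence packing, sketched here; the greedy strategy is an assumption, not a required method. The `split_script` helper is hypothetical, and it assumes sentences end in `.`, `!`, or `?` followed by whitespace (abbreviations such as "Dr." would be split wrongly).

```python
import re
from math import ceil

WORDS_PER_SECOND = 2
MIN_SECONDS, MAX_SECONDS = 4, 15
MAX_WORDS = WORDS_PER_SECOND * MAX_SECONDS  # 30 words fit in one segment


def split_script(script: str) -> list[str]:
    """Hypothetical helper: greedily pack whole sentences into segments."""
    # Assumption: naive sentence detection on terminal punctuation.
    sentences = re.split(r"(?<=[.!?])\s+", script.strip())
    segments: list[str] = []
    current: list[str] = []
    for sentence in sentences:
        words = sentence.split()
        if len(words) > MAX_WORDS:
            raise ValueError("one sentence exceeds 15s; split at a beat manually")
        if len(current) + len(words) > MAX_WORDS:
            segments.append(" ".join(current))  # close the segment before it overflows
            current = []
        current.extend(words)
    if current:
        segments.append(" ".join(current))
    return segments


# Placeholder script: three sentences of 28, 16, and 16 words.
script = " ".join(" ".join(["word"] * n) + "." for n in (28, 16, 16))
durations = [max(MIN_SECONDS, ceil(len(s.split()) / WORDS_PER_SECOND))
             for s in split_script(script)]
print(durations)  # [14, 8, 8]
```

Greedy packing can leave a very short final segment that gets bumped to 4s, so it may be worth rebalancing by hand in that case.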

## Plan summary template

Always include the duration math when surfacing the plan:

> "Script: 47 words → ~24s total speech → 2 segments. Seg 1: 24 words / 12s (480cr). Seg 2: 23 words / 12s (480cr). Total Seedance: 960cr. OK to proceed, or want to adjust duration / pacing?"

The user can override the plan (`"do it as 3 shorter segments"` / `"pad each to 15s"`) before any credit is spent.
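
A minimal sketch that fills in the template from per-segment word counts, so the numbers shown to the user stay consistent. The `plan_summary` helper is hypothetical, and it assumes 2 words per second, a flat 40cr/s, no padding, and segments that already fit within 15s.

```python
from math import ceil

CREDITS_PER_SECOND = 40  # assumption: approximate 1080p R2V rate


def plan_summary(words_per_segment: list[int]) -> str:
    """Hypothetical helper: render the duration and cost math as one line."""
    # Assumption: no padding, and every segment is already at most 30 words.
    durations = [max(4, ceil(w / 2)) for w in words_per_segment]
    total_words = sum(words_per_segment)
    parts = [
        f"Script: {total_words} words → ~{ceil(total_words / 2)}s total speech"
        f" → {len(durations)} segments."
    ]
    for i, (words, secs) in enumerate(zip(words_per_segment, durations), start=1):
        parts.append(f"Seg {i}: {words} words / {secs}s ({secs * CREDITS_PER_SECOND}cr).")
    parts.append(f"Total Seedance: {sum(durations) * CREDITS_PER_SECOND}cr.")
    parts.append("OK to proceed, or want to adjust duration / pacing?")
    return " ".join(parts)


print(plan_summary([24, 23]))  # the 47-word, 2-segment plan from the template
```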

## How to apply

1. If the user gives a paragraph of speech-style text, ask once: "Should the character SPEAK this (audio on, dialogue-matched), or use it as direction only?" Skip the question on regeneration requests where the intent is obvious.
2. Count script words per segment. Compute `ceil(words / 2)` seconds → that's the tight duration (bump to 4 if lower, split the segment if above 15).
3. Use **`The person says: "..."`** unless the reference image / brief explicitly identifies gender. Don't infer gender from filenames or first-name guesses.
4. Place the script verbatim inside the scene description; keep camera / lighting / framing context around the quote.
5. For pure action prompts (no spoken content), leaving out the quoted speech is fine, but first confirm that nothing is meant to be spoken.
6. Always show the duration + cost math in the plan summary so the user can override before credits are spent.
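
The verbatim-script and tight-duration steps above could be double-checked with a small preflight sketch. The `preflight` helper, its messages, and the sample script are hypothetical; it assumes the quote follows `says: ` and that up to 2s of padding is acceptable.

```python
from math import ceil


def preflight(prompt: str, script: str, duration: int) -> list[str]:
    """Hypothetical helper: list rule violations for one spoken segment."""
    problems = []
    # Assumption: the script appears as says: "<script>" in the prompt.
    if f'says: "{script}"' not in prompt:
        problems.append("script is not quoted verbatim")
    tight = max(4, ceil(len(script.split()) / 2))
    if tight > 15:
        problems.append("script needs splitting")
    elif not tight <= duration <= min(tight + 2, 15):  # allow up to 2s of padding
        problems.append("duration is not tight")
    return problems


script = "Fresh coffee in under a minute"  # made-up 6-word script
print(preflight(f'The person says: "{script}".', script, 4))  # []
print(preflight("The person speaks enthusiastically.", script, 15))
# ['script is not quoted verbatim', 'duration is not tight']
```

Returning a list rather than raising leaves room for a deliberate user override such as padding to 15s.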
