---
name: When `spy brands --search` returns 0 — research and add the brand on demand
description: When a user asks for a brand's ads / DNA / inspo and the search comes back empty, don't dead-end. Confirm the user wants to add it via AskUserQuestion, resolve the brand's Facebook page URL (homepage scrape → web search → ask), then run `quickdesign spy add <fb-input>` to register it. The BFF inserts the row, LLM-categorizes it, and triggers an initial Meta Ad Library scrape (~10s) in one call. Don't auto-add — paid endpoint with no rate limit, always gate via AskUserQuestion.
---

The Spy Brands library is curated, not exhaustive. When a user asks for ads from a brand that isn't indexed yet, `quickdesign spy brands --search "<X>"` returns `[]`. Before v0.6.0 this was a dead end. There is now an add path, but use it carefully: it's auth-only with no rate limit, and a misadded brand needs manual cleanup until `spy remove` ships.

## When this rule fires

The `0 results` trigger is shared between two scenarios; they need different responses:

| User intent signal | Response |
|---|---|
| **Ad-seeking** ("get me ads from X", "analyze X's ads", "inspo from X for my campaign") | Missing brand = blocker. Proceed to confirm + add. |
| **Exploratory search** ("is X in the library?", "do we have X?", "list brands matching X") | Report the miss. Offer add as ONE option but don't push — the user wasn't necessarily asking for the data. |

Don't auto-add in either case. Even ad-seeking users deserve a confirmation gate (cardinal rule #5 + #6) — the add hits Meta Ad Library and inserts a public-DB row.

## Pre-flight check

Before declaring a real miss, rule out a search-matching failure. The v0.5.3 search fix already handles diacritics and prefix/suffix wrapping (`flufie` ↔ `Flufié`, `myflufie` → `Flufié`, `https://myflufie.com` → `Flufié`). If the brand name has unusual characters, try a few variants anyway, in case the BFF you're hitting isn't running v0.5.3 yet:

```bash
quickdesign spy brands --search "flufie"
quickdesign spy brands --search "flufié"
quickdesign spy brands --search "myflufie"
```

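If every variant returns `[]`, treat the brand as not indexed. It may still exist under a different name; the dedup check in Step 3 catches that case with a 409.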
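
A minimal sketch of this check as a loop. `first_matching_variant` is a hypothetical helper. A miss returns `[]`, and the CLI writes JSON to stdout and diagnostics to stderr.

```bash
# Hypothetical helper: print the first spelling that returns results.
# Exit status: 0 = hit, 1 = every variant missed, 2 = non-zero exit or no output.
first_matching_variant() {
  for variant in "$@"; do
    # Don't count a non-zero exit as a miss.
    result=$(quickdesign spy brands --search "$variant") || return 2
    # Ignore whitespace so pretty-printed output still compares equal.
    compact=$(printf '%s' "$result" | tr -d '[:space:]')
    case "$compact" in
      "[]") continue ;;                        # miss: try the next variant
      "")   return 2 ;;                        # no output is not a miss
      *)    printf '%s\n' "$variant"; return 0 ;;
    esac
  done
  return 1
}
```

Call it as `first_matching_variant flufie flufié myflufie`. Only status 1 counts as a miss; status 2 means the CLI exited non-zero or printed nothing, so it shouldn't trigger the add flow.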

## Workflow when the user wants ads from a missing brand

### Step 1 — confirm via `AskUserQuestion`

Never auto-add. Surface the choice:

```
Brand X isn't in the Spy Brands library yet. How should we proceed?

  (a) Add it now — research the brand's Facebook page, register, scrape
      the first batch of ads (~10s). Recommended.
  (b) Try a different spelling — re-search with variants.
  (c) Skip — pick a different brand or abort.
```

### Step 2 — resolve the Facebook page URL or ID

The `quickdesign spy add` command accepts ONE of (in order of preference):
1. **Numeric page ID**, e.g. `258418472728406`. Most reliable; bypasses the BFF's slug-resolve Playwright probe entirely.
2. Facebook page URL: `https://facebook.com/<slug>`, `fb.com/<slug>`, `m.facebook.com/...`. The BFF runs a Playwright Ad Library probe to resolve the slug to a numeric ID; this fails for ~10-20% of slugs (page renamed, page geo-restricted, or the brand uses a non-obvious URL handle).
3. Meta Ad Library URL with `view_all_page_id=<id>`: **avoid for now**. The BFF's `extractPageId()` parser doesn't extract `view_all_page_id` from query strings cleanly; passing a full Ad Library URL has been observed to create garbage brand entries (the URL itself becomes the slug). If the user gives you an Ad Library URL, parse out the `view_all_page_id=...` value yourself and pass JUST the numeric ID to the CLI.
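
One way to keep Ad Library URLs away from the CLI is to normalize the input first. This is a sketch; `normalize_fb_input` is a hypothetical helper, not a `quickdesign` subcommand.

```bash
# Hypothetical helper: print a value suitable for `spy add`, or fail.
normalize_fb_input() {
  case "$1" in
    *view_all_page_id=*)
      # Keep only the digits that follow view_all_page_id=.
      id=$(printf '%s\n' "$1" | sed -n 's/.*view_all_page_id=\([0-9][0-9]*\).*/\1/p')
      [ -n "$id" ] || return 1
      printf '%s\n' "$id"
      ;;
    *facebook.com/ads/library*)
      # Ad Library URL with no page ID: refuse rather than risk a garbage row.
      return 1
      ;;
    *)
      # Numeric IDs and page URLs pass through unchanged.
      printf '%s\n' "$1"
      ;;
  esac
}

normalize_fb_input "https://www.facebook.com/ads/library/?active_status=active&view_all_page_id=155577444523958"
# → 155577444523958
```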

Work through (a) to (d) in order, moving down when a step fails. (a), (b), and (d) are ways to find the page; (c) covers what to do when a URL you found is rejected:

**(a) Scrape the brand's homepage for the FB link** — usually the cheapest. Use `WebFetch` or the `firecrawl-scrape` skill on the brand's website (the user's request typically mentions a URL like `myflufie.com`). Look for `<a href="https://www.facebook.com/...">` in the page source / footer. Pass the discovered URL to `spy add`.
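
If you have the raw HTML, the link hunt can be sketched as below. `extract_fb_links`, the `examplebrand` handle, and the list of share/widget paths to skip are all illustrative assumptions; the pattern only sees double-quoted `href` attributes present in the static source.

```bash
# Hypothetical helper: read HTML on stdin, print candidate Facebook page URLs.
extract_fb_links() {
  grep -oE 'href="https?://(www\.|m\.)?(facebook|fb)\.com/[^"]+' |
    sed 's/^href="//' |
    # Assumed skip list: share buttons and embedded widgets are not pages.
    grep -vE '\.com/(sharer(\.php|/)|share\.php|dialog/|plugins/)' |
    sort -u
}

printf '%s\n' '<a href="https://www.facebook.com/sharer/sharer.php?u=x">Share</a> <a href="https://www.facebook.com/examplebrand">FB</a>' |
  extract_fb_links
# → https://www.facebook.com/examplebrand
```

No output (for example, a footer rendered by JavaScript) means moving on to (b). More than one line means picking the URL that matches the brand, not the first one.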

**(b) Web search "<brand-name> facebook page"** — use `WebSearch`. Pick the result whose URL is `facebook.com/<slug>` and whose title matches the brand. Skip personal pages, fan pages, and pages clearly belonging to a different entity. Pass the URL to `spy add`.

**(c) If `spy add <slug-url>` returns 400 with `Could not resolve "..." to a numeric Facebook page ID`,** the slug-resolve Playwright probe gave up. **Don't keep retrying URL variants.** The probe can fail even when the URL is correct (e.g. `Bombas` failed to resolve even though `facebook.com/bombas` is the page's actual URL). Pivot to (d) below.

**(d) Ask the user for the numeric page ID** — most reliable fallback. One short prose question pointing them at Meta Ad Library, since copying a page ID from there takes them ~15 seconds:

```
Couldn't auto-resolve <brand>'s Facebook page from the slug. Could you grab
the numeric page ID for me?

  1. Open https://www.facebook.com/ads/library/
  2. Search "<brand>" in the brand search field
  3. Click the brand to open its ad library page
  4. Copy the value of `view_all_page_id=` from the URL
     (e.g. for `?...&view_all_page_id=155577444523958`, copy
     `155577444523958`)
  5. Paste it back to me
```

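Then call `quickdesign spy add <numeric-id>` with the ID they paste. If they paste the whole Ad Library URL instead, extract the `view_all_page_id` value first. The numeric ID path skips the Playwright slug-resolve probe and goes straight to the Meta API.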

If the user doesn't know how / doesn't want to look it up, fall back to "skip" — don't loop. Tell them the brand can't be added in this turn and continue with the parts of the original task that don't depend on it.

### Step 3 — register the brand

```bash
quickdesign spy add <facebook-input> --human
```

The BFF will:
1. Resolve `<facebook-input>` to a numeric page ID (handles slugs and page URLs; Ad Library URLs are unreliable, see Step 2).
2. Dedup-check by `facebook_page_id`. Returns 409 with the existing `brandId` if already indexed (different name / spelling than what the user asked for).
3. Fetch the canonical page name from a 1-ad probe.
4. Ask Claude Opus 4.6 to pick the most specific category from the 20 seeded labels (or use `--category <slug-or-uuid>` to override).
5. Generate kebab-case slug.
6. Insert the row with `idx=9999` (newest-first sort).
7. Run `fetchEnrichAndSaveBrandAds()` inline — Meta API + Playwright fallback, enriches with creative previews, upserts ads. **This is what makes the call ~10s.**
8. Return `{ success, data: brandRow, suggestedCategory }` plus initial `ad_count`.

### Step 4 — verify identity before continuing

The BFF doesn't validate that the FB page actually belongs to the brand the user asked for. If you resolved the page URL via web search, it's possible you registered the wrong page. Surface the result for verification:

```
✓ Registered "<page name>" (id=<uuid>, slug=<slug>, category=<llm-pick>)
   First ads:
   - "<ad 1 title>"
   - "<ad 2 title>"
```

If either the page name or the first ads obviously don't match what the user wanted, flag it immediately. There's no `spy remove` yet — misadds need manual cleanup via Supabase SQL Editor. The user should know now, not three operations later.
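
A rough substring test can help spot an obvious name mismatch. This is only a heuristic sketch with hypothetical helpers (`squash`, `names_overlap`); a match does not prove identity, so still show the user the page name and first ads.

```bash
# Hypothetical helper: lowercase, then keep only ASCII letters and digits.
# Accented characters are dropped, so "Flufié" becomes "flufi".
squash() {
  printf '%s' "$1" | LC_ALL=C tr 'A-Z' 'a-z' | LC_ALL=C tr -cd 'a-z0-9'
}

# Hypothetical helper: succeed if either squashed name contains the other.
names_overlap() {
  a=$(squash "$1")
  b=$(squash "$2")
  # An empty result (e.g. a non-Latin name) would match anything, so fail.
  if [ -z "$a" ] || [ -z "$b" ]; then return 1; fi
  case "$a" in *"$b"*) return 0 ;; esac
  case "$b" in *"$a"*) return 0 ;; esac
  return 1
}

if names_overlap "myflufie" "Flufié"; then echo "plausible"; else echo "flag it"; fi
# → plausible
```

An accent in the middle of a word (`Aime` vs `Aimé Leon Dore`) produces a false alarm, which errs on the side of asking.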

**Special case — `ad_count: 0` on a successful add:** Two distinct causes:
1. **Meta API genuinely has no active ads for this brand.** The brand legitimately doesn't run paid Meta ads (common for premium / editorial brands like Aimé Leon Dore). Brand row is fine; nothing to scrape.
2. **Initial scrape silently failed or timed out.** The BFF's `fetchEnrichAndSaveBrandAds()` call inside add can return empty even when ads exist — most often a 504 on the Playwright fallback path.

To distinguish: open `https://www.facebook.com/ads/library/?active_status=active&view_all_page_id=<page_id>` in a browser. If you see ads there but `ad_count: 0` was returned, it's case 2 — partial failure, the brand row is otherwise correct. There's no `quickdesign spy refresh-ads` subcommand yet to retry; flag this for the user as a known follow-up. If the Ad Library page itself is empty, it's case 1 — accept and move on.
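
The same check as a small sketch. Both helper names are hypothetical, and the `yes`/`no` argument stands for what a person sees on the Ad Library page; nothing here fetches it.

```bash
# Hypothetical helper: build the Ad Library URL to open for a numeric page ID.
adlib_url() {
  case "$1" in
    ''|*[!0-9]*) echo "page ID must be numeric" >&2; return 1 ;;
  esac
  printf 'https://www.facebook.com/ads/library/?active_status=active&view_all_page_id=%s\n' "$1"
}

# Hypothetical helper. $1 = ad_count from the add, $2 = ads visible in browser (yes/no).
diagnose_ad_count() {
  if [ "$1" -gt 0 ]; then
    echo "ok: ads were saved"
  elif [ "$2" = "yes" ]; then
    echo "case 2: scrape failed, flag as follow-up"
  else
    echo "case 1: no active ads, move on"
  fi
}

diagnose_ad_count 0 yes
# → case 2: scrape failed, flag as follow-up
```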

### Step 5 — continue with the original task

```bash
quickdesign spy brand-ads <new-id> --status active --sort most_impressions --human
```

…or `spy best-ads`, brand DNA scrape, etc. — whatever the user originally asked for.

## What NOT to do

- ❌ **Auto-add silently.** Always `AskUserQuestion` first. Cardinal rule #5 (confirmation gates) applies even though `spy add` doesn't burn user-visible credits — it does hit Meta Ad Library and creates a public DB row that other users will see in `spy brands` lists.
- ❌ **Loop the FB-resolve step indefinitely.** If strategies (a) (b) (c) all fail, accept that the brand can't be added in this turn. Tell the user, suggest they grab the FB URL manually.
- ❌ **Force-add when 409 fires.** The dedup means the brand already exists under a different name. The CLI surfaces the existing `brandId` in stderr — short-circuit to that ID instead of nagging the user.
- ❌ **Add multiple brands without confirming each one.** If the user's request involves N brands ("compare X, Y, Z's ads"), surface ALL the misses in one `AskUserQuestion` with a multi-select, not N separate prompts, and add only the brands they select.
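
For the multi-brand case, one approach is to search every brand first and collect the misses before asking anything. `list_missing_brands` is a hypothetical helper. A miss returns `[]`, and the CLI writes JSON to stdout.

```bash
# Hypothetical helper: print one line per brand whose search came back empty.
# It only searches; it never calls `spy add`.
list_missing_brands() {
  for brand in "$@"; do
    # Don't count a non-zero exit as a miss: stop with status 2.
    result=$(quickdesign spy brands --search "$brand") || return 2
    if [ "$(printf '%s' "$result" | tr -d '[:space:]')" = "[]" ]; then
      printf '%s\n' "$brand"
    fi
  done
}
```

Each output line of `list_missing_brands "X" "Y" "Z"` becomes one option in the multi-select; empty output with status 0 means there is nothing to ask, and status 2 means the helper stopped before checking every brand.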

## Cost / latency expectations

Set the user's expectations in the plan summary BEFORE running `spy add`:

> **Step:** Register `<brand>` in Spy Brands → fetch first batch of ads.
> **Cost:** 0 credits (server-side Meta API call).
> **Latency:** ~10s (Meta Ad Library scrape blocks the response).

The CLI emits a one-line stderr notice during the wait so the user sees the "fetching first ads" message even in auto mode.

## Cleanup of misadds

Until `spy remove` ships:
1. Get the brand UUID from the previous `spy add` output.
2. Send the user the SQL needed: `DELETE FROM spy_brand_ads WHERE brand_id = '<uuid>'; DELETE FROM spy_brands WHERE id = '<uuid>';`
3. They run it via Supabase Studio's SQL Editor (agents are forbidden from touching the live DB per CLAUDE.md).
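
A sketch for step 2 that only prints the SQL and never connects to the database. `cleanup_sql` and the sample UUID are hypothetical; the UUID format check and the `BEGIN`/`COMMIT` wrapper are additions to the two statements above.

```bash
# Hypothetical helper: print cleanup SQL for the user to run themselves.
cleanup_sql() {
  # Refuse anything that isn't UUID-shaped (e.g. a slug or page ID pasted by mistake).
  if ! printf '%s\n' "$1" | grep -qE '^[0-9a-fA-F]{8}(-[0-9a-fA-F]{4}){3}-[0-9a-fA-F]{12}$'; then
    echo "not a UUID: $1" >&2
    return 1
  fi
  # Ads first, then the brand row, in one transaction.
  printf '%s\n' \
    "BEGIN;" \
    "DELETE FROM spy_brand_ads WHERE brand_id = '$1';" \
    "DELETE FROM spy_brands WHERE id = '$1';" \
    "COMMIT;"
}

cleanup_sql 123e4567-e89b-12d3-a456-426614174000
```

The transaction means that if the second `DELETE` fails, the first is rolled back rather than leaving a brand row with its ads removed.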
