---
name: Seedance R2V audio_urls for voice continuity — never TTS+lipsync chain
description: Seedance 2.0 R2V accepts `audio_urls[]` (max 3 files, mp3/wav, 2-15s each, ≤15MB) as a reference for the voice character it generates. For multi-segment videos that need a consistent voice, extract segment 1's native audio and pass it as `--reference-audio` to subsequent segments. Do NOT orchestrate a TTS + voice-clone + lipsync pipeline for this; it's the wrong tool, costs ~2x as much, and lipsync `sync_mode=cut_off` shrinks segments unpredictably.
---

When a multi-segment UGC video needs **voice continuity** (the speaker sounds like the same person in every segment), use Seedance R2V's native `audio_urls` reference parameter, not a TTS+lipsync chain.

## The right way

1. **Segment 1**: standard Seedance R2V with native audio. Put the script in the prompt as quoted speech and leave `--generate-audio` on (default). This establishes "the voice".

2. **Audio extraction**:
   ```bash
   quickdesign video extract-audio seg1.mp4 -o seg1-audio.mp3
   # OR raw ffmpeg fallback:
   # ffmpeg -y -i seg1.mp4 -vn -acodec libmp3lame -q:a 2 seg1-audio.mp3
   ```
   No manual upload is needed: when `--reference-audio` is given a local path, the CLI uploads the file automatically.

3. **Segments 2..N**: pass the extracted audio as the voice reference. Each segment's prompt has its own quoted speech; Seedance generates new native audio for that segment while matching the voice character of the reference:
   ```bash
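   # Replace the <...> placeholders; keep them quoted so the shell does not read < > as redirection.
   # Reuse the same seg1-audio.mp3 for every segment 2..N.
   quickdesign video generate \
     --provider seedance \
     --reference-image "<same-or-different-image>" \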
     --reference-audio ~/path/to/seg1-audio.mp3 \
     -p "<scene + 'The person says: \"...\"' + no-music + no-subs + 9:16>" \
     --duration 12 --resolution 1080p --aspect-ratio 9:16 \
     --wait -o segN.mp4
   ```

4. **Concat** with `quickdesign video concat` (or `ffmpeg -c copy`). Stream copy works without re-encoding because every segment is a fresh Seedance R2V output with the same codec, resolution, and audio params.
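
The four steps can be chained in one script. This is a minimal sketch, assuming one reference image for all segments and the flags from step 3. The helpers `run` and `voice_locked`, the `DRY_RUN` switch, and the names `segments.txt` and `final.mp4` are hypothetical. It uses the ffmpeg concat demuxer for step 4.

```bash
# Hypothetical switch: 1 (default) prints each command, any other value executes it.
DRY_RUN="${DRY_RUN:-1}"

run() {
  if [ "$DRY_RUN" = 1 ]; then printf '%s\n' "$*"; else "$@"; fi
}

# Hypothetical helper. Usage: voice_locked IMAGE PROMPT1 [PROMPT2 ...]
voice_locked() {
  image="$1"; shift
  n=1
  : > segments.txt  # input list for the ffmpeg concat demuxer
  for prompt in "$@"; do
    if [ "$n" -eq 1 ]; then
      # Step 1: no audio reference, so this segment establishes the voice.
      run quickdesign video generate --provider seedance \
        --reference-image "$image" -p "$prompt" \
        --duration 12 --resolution 1080p --aspect-ratio 9:16 \
        --wait -o seg1.mp4 || return 1
      # Step 2: extract the voice once.
      run quickdesign video extract-audio seg1.mp4 -o seg1-audio.mp3 || return 1
    else
      # Step 3: every later segment references segment 1's audio.
      run quickdesign video generate --provider seedance \
        --reference-image "$image" --reference-audio seg1-audio.mp3 -p "$prompt" \
        --duration 12 --resolution 1080p --aspect-ratio 9:16 \
        --wait -o "seg$n.mp4" || return 1
    fi
    printf "file 'seg%s.mp4'\n" "$n" >> segments.txt
    n=$((n + 1))
  done
  # Step 4: join the segments without re-encoding.
  run ffmpeg -y -f concat -i segments.txt -c copy final.mp4
}
```

Preview with `voice_locked host.png "$p1" "$p2" "$p3"` (placeholder arguments), then set `DRY_RUN=0` and call it again to generate. Segments 2..N depend only on segment 1's audio, not on each other.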

## Why NOT TTS + lipsync

A typical wrong-pipeline run:
- Seg 1: native Seedance R2V (correct)
- Segs 2/3 (wrong): extract audio → voice-clone → TTS for segs 2/3 → 2 silent Seedance R2V runs → 2 lipsync runs → concat

Problems:
- Length drift: the result comes out short (35s instead of the 45s target) because lipsync's `sync_mode=cut_off` truncates each silent video to its TTS audio length.
- Cost: ~2x the `audio_urls` approach (clone + TTS + lipsync = ~330 wasted credits per video).
- Wall time: ~12-15 min vs ~6-8 min for the `audio_urls` approach.
- Orchestration risk: each step (clone → TTS → silent gen → lipsync) is a separate API call, so one transient failure stalls the whole pipeline. `audio_urls` is one parameter on the generation call you already make.
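
The length drift is simple arithmetic. A small sketch of `cut_off` truncating the silent video to the TTS audio length; the helper `cut_off_total` and the per-segment durations are hypothetical, chosen only so the totals match the 45s and 35s figures.

```bash
# Hypothetical helper. Each argument is VIDEO_SECONDS:AUDIO_SECONDS (integers).
# cut_off truncates the silent video to the TTS audio length.
cut_off_total() {
  total=0
  for pair in "$@"; do
    video="${pair%%:*}"
    audio="${pair##*:}"
    if [ "$audio" -lt "$video" ]; then kept="$audio"; else kept="$video"; fi
    total=$((total + kept))
  done
  echo "$total"
}

cut_off_total 15:15 15:15 15:15  # audio fills every segment → 45
cut_off_total 15:15 15:10 15:10  # TTS for segs 2/3 runs 10s each → 35
```

The TTS length depends on the script and speaking rate, so the shortfall is not known until the TTS step has run.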

## How to apply

- Whenever the user says "voice continuity" / "same voice" / "use this audio as reference" → think `--reference-audio`, not TTS.
- Plan template for multi-segment UGC:
  > "Voice-locked multi-segment: Seg 1 native audio → extract → pass to Segs 2..N as `--reference-audio` (Seedance R2V native voice matching). Cost ≈ N× R2V (no extra orchestration)."
- Reserve TTS + voice-clone + lipsync for cases where the user explicitly wants a SCRIPTED voice (e.g. dubbing a custom voice over Seedance video), not for character voice continuity.
- Constraints: `--reference-audio` is repeatable, up to 3 audio refs per call; mp3/wav, 2-15s each, ≤15MB.
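
The count, format and duration constraints can be checked locally before spending credits. A minimal pre-flight sketch, assuming `ffprobe` is installed; `probe_duration` and `check_audio_refs` are hypothetical helpers, not CLI commands.

```bash
# Hypothetical helper: prints the container duration in seconds.
probe_duration() {
  ffprobe -v error -show_entries format=duration \
    -of default=noprint_wrappers=1:nokey=1 "$1"
}

# Hypothetical helper: returns non-zero at the first violated constraint.
check_audio_refs() {
  if [ "$#" -lt 1 ] || [ "$#" -gt 3 ]; then
    echo "expected 1-3 audio refs, got $#" >&2; return 1
  fi
  for f in "$@"; do
    case "$f" in
      *.mp3|*.wav) ;;
      *) echo "$f: not mp3/wav" >&2; return 1 ;;
    esac
    dur="$(probe_duration "$f")" || return 1
    # awk handles the fractional comparison; non-numeric output becomes 0 and fails.
    if ! awk -v d="$dur" 'BEGIN { exit !(d + 0 >= 2 && d + 0 <= 15) }'; then
      echo "$f: duration ${dur}s outside 2-15s" >&2; return 1
    fi
  done
}
```

Run `check_audio_refs seg1-audio.mp3` right after extraction. MP3 encoder padding can push audio from a 15s segment slightly past 15s; adding `-t 14` before the output filename in the ffmpeg fallback trims it back into range.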

## What `audio_urls` does and does not do

- **Does**: lock the voice character (timbre, pacing, accent feel) across segments.
- **Does not**: dictate WHAT is said in each segment. Each segment's prompt determines the words via quoted speech.
- **Does not**: remove the need for `--generate-audio` to be on. The reference only anchors the voice character; each segment still generates its own dialogue audio.
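
In practice the reference stays fixed while the quoted speech changes per segment. A rough sketch of that split; `build_prompt`, `segment_args`, `VOICE_REF`, and the sample lines are hypothetical, for illustration.

```bash
# Hypothetical variable: the fixed voice anchor for segments 2..N.
VOICE_REF="seg1-audio.mp3"

# Hypothetical helper: scene + quoted speech + no-music / no-subs / 9:16 wording.
build_prompt() {
  printf '%s The person says: "%s" No music score. No subtitles or on-screen text. Vertical 9:16 format.\n' "$1" "$2"
}

# Hypothetical helper: prints the voice-related arguments, one per line.
# --generate-audio is omitted because it is on by default.
segment_args() {
  printf '%s\n' --reference-audio "$VOICE_REF" -p "$(build_prompt "$1" "$2")"
}

segment_args "Kitchen, handheld selfie." "Here is what changed after a week."
segment_args "Same kitchen, closer shot." "Would I buy it again? Yes."
```

Both calls print the same `--reference-audio` value; only the `-p` text differs.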
